# Brand Voice Plugin

A [Tribe AI](https://tribe.ai) plugin for Claude Cowork. Built as a Cowork launch partner.

The brand knowledge that makes a company recognizable rarely lives anywhere useful. It's in a deck from 2022, a Confluence page no one's updated since the last rebrand, and the instincts of a few senior people who've been there long enough to just know. When sales reps generate outreach with AI and new hires produce content in their first week, that knowledge is exactly what gets lost.

Brand Voice transforms scattered brand materials into enforceable AI guardrails. It searches across Notion, Confluence, Google Drive, Box, SharePoint, Figma, Slack, Gong, and Granola to discover how your company actually communicates, then creates LLM-ready brand guidelines and validates every piece of AI-generated content against them. Claude doesn't just write faster. It writes like you.

## Features

### 1. Brand Discovery
Your brand knowledge is buried across Notion, Confluence, Google Drive, Gong, Slack, and years of sales calls and meeting transcripts. Brand Voice searches all of it (style guides, pitch decks, email templates, transcripts, design systems) to distill your strongest brand signals into a single, current source of truth. The result is grounded in how your best people actually communicate, not just in how a three-year-old style guide says they should.

**Slash Command:** `/brand-voice:discover-brand`

```
/brand-voice:discover-brand
/brand-voice:discover-brand Acme Corp
```
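
To show how a recent transcript ranks against an old style guide, here is a minimal sketch of ranking by source category and five weighted factors. The `Source` fields and the sample sources are hypothetical; the weights and the recency scale come from the plugin's algorithm, which is described in `skills/discover-brand/references/source-ranking.md`.

```python
from dataclasses import dataclass
from datetime import date

# Category weights for the two categories used below.
CATEGORY_WEIGHT = {"AUTHORITATIVE": 1.0, "CONVERSATIONAL": 0.6}


@dataclass(frozen=True)
class Source:
    """Hypothetical record for one discovered document."""
    title: str
    platform: str
    category: str
    updated: date
    explicitness: float
    authority: float
    specificity: float
    consistency: float


def recency(source: Source, today: date) -> float:
    """Return the recency score for the source's age."""
    age_days = max((today - source.updated).days, 0)
    if age_days <= 183:   # within the last 6 months
        return 1.0
    if age_days <= 365:   # within the last year
        return 0.7
    if age_days <= 730:   # within the last 2 years
        return 0.4
    return 0.1


def score(source: Source, today: date) -> float:
    """Return the weighted sum of the five factors, times the category weight."""
    factors = (
        recency(source, today) * 0.30
        + source.explicitness * 0.25
        + source.authority * 0.20
        + source.specificity * 0.15
        + source.consistency * 0.10
    )
    return factors * CATEGORY_WEIGHT[source.category]


def rank(sources: list[Source], today: date) -> list[Source]:
    """Sort sources from strongest to weakest signal."""
    return sorted(sources, key=lambda s: score(s, today), reverse=True)


# Hypothetical sample data.
found = [
    Source("Old style guide", "Confluence", "AUTHORITATIVE", date(2022, 1, 1), 1.0, 1.0, 0.7, 0.7),
    Source("Recent sales call", "Gong", "CONVERSATIONAL", date(2024, 12, 1), 0.2, 0.4, 0.7, 0.4),
]
print([s.title for s in rank(found, date(2025, 1, 1))])
# ['Old style guide', 'Recent sales call']  (scores 0.655 and 0.345)
```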

### 2. Guideline Generation
Brand Voice synthesizes your materials into LLM-ready guidelines: voice pillars, tone parameters, a "We Are / We Are Not" framework that gives Claude a clear operating boundary, and terminology standards that reflect real company language rather than aspirational copy. The same guardrails that keep veteran teams on-brand help new hires produce quality content in week one instead of month three.

**Slash Command:** `/brand-voice:generate-guidelines`

```
/brand-voice:generate-guidelines
/brand-voice:generate-guidelines from the discovery report and these 3 PDFs
```
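
As a rough illustration of what "LLM-ready" can mean, this sketch renders voice pillars, "We Are / We Are Not" pairs, and terminology into short, explicit instructions (tone parameters are left out for brevity). The `Guidelines` class, its fields, and the sample values are hypothetical; the real output format is defined in `skills/guideline-generation/references/guideline-template.md`.

```python
from dataclasses import dataclass


@dataclass(frozen=True)
class Guidelines:
    """Hypothetical shape for generated guidelines, not the plugin's schema."""
    pillars: list[str]
    boundaries: list[tuple[str, str]]  # ("we are", "we are not") pairs
    terminology: dict[str, str]        # discouraged term -> preferred term

    def to_prompt(self) -> str:
        """Render a pillars line, then one line per boundary and per term."""
        lines = ["Voice pillars: " + ", ".join(self.pillars)]
        lines += [f"We are {yes}. We are not {no}." for yes, no in self.boundaries]
        lines += [f'Say "{good}", not "{bad}".' for bad, good in self.terminology.items()]
        return "\n".join(lines)


# Hypothetical sample values.
sample = Guidelines(
    pillars=["clarity", "warmth"],
    boundaries=[("confident", "arrogant")],
    terminology={"users": "customers"},
)
print(sample.to_prompt())
# Voice pillars: clarity, warmth
# We are confident. We are not arrogant.
# Say "customers", not "users".
```

Pairing each trait with its opposite marks where the trait stops, which a single adjective such as "confident" does not do.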

### 3. Brand Voice Enforcement
Every piece of AI-generated content (sales emails, proposals, marketing pages, press releases) is written against your guidelines from the start. Voice stays constant while tone flexes by context: formality, energy, and technical depth adapt automatically depending on whether you're writing a cold email, an enterprise proposal, or a LinkedIn post. Tone drift and positioning gaps get caught before they reach a prospect or investor.

**Slash Command:** `/brand-voice:enforce-voice`

```
/brand-voice:enforce-voice Draft a cold email to a VP of Sales at a mid-market SaaS company
/brand-voice:enforce-voice Write a LinkedIn post announcing our new feature
```
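
The "voice is constant, tone flexes" model can be sketched as one fixed set of voice traits plus a per-context lookup. The traits and the `brief` helper are sample choices for illustration; the tone values come from the plugin's own tone matrix in `skills/brand-voice-enforcement/references/voice-constant-tone-flexes.md`.

```python
# Hypothetical voice traits: identical for every content type.
VOICE = ("confident", "direct")

# Tone matrix rows: Cold outreach, Enterprise proposal, Social media.
TONE = {
    "cold_email": {"formality": "Medium", "energy": "High", "technical_depth": "Low"},
    "enterprise_proposal": {"formality": "High", "energy": "Medium", "technical_depth": "High"},
    "linkedin_post": {"formality": "Low-Medium", "energy": "High", "technical_depth": "Low"},
}


def brief(content_type: str) -> dict:
    """Hypothetical helper: pair the fixed voice with the tone for one context."""
    if content_type not in TONE:
        raise ValueError(f"no tone defined for {content_type!r}")
    return {"voice": VOICE, "tone": TONE[content_type]}


email, proposal = brief("cold_email"), brief("enterprise_proposal")
print(email["voice"] == proposal["voice"])  # True: voice stays constant
print(email["tone"] == proposal["tone"])    # False: tone flexes
```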

### Open Questions
When the plugin encounters ambiguity it can't resolve (conflicting documents, missing guidelines, or a gap between the stated brand and the practiced one), it surfaces open questions for team discussion. Every question includes an agent recommendation, turning ambiguity into a "confirm or override" interaction rather than a dead end.
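
A minimal sketch of the "confirm or override" pattern, assuming a hypothetical `OpenQuestion` record and made-up sample text (the plugin's actual format may differ):

```python
from dataclasses import dataclass
from typing import Optional


@dataclass(frozen=True)
class OpenQuestion:
    """Hypothetical record: a question always carries a recommendation."""
    question: str
    recommendation: str

    def resolve(self, override: Optional[str] = None) -> str:
        """Confirm the recommendation, or replace it with the team's answer."""
        return self.recommendation if override is None else override


# Hypothetical sample question.
q = OpenQuestion(
    question='The style guide says "clients" but sales calls say "customers". Which is standard?',
    recommendation="customers",
)
print(q.resolve())           # customers
print(q.resolve("clients"))  # clients
```

Because `recommendation` is a required field in this sketch, a question cannot be created without a default answer.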

## MCP Connectors

| Connector | URL | Purpose |
|-----------|-----|---------|
| **Notion** | `https://mcp.notion.com/mcp` | Discovery backbone — federates across connected Google Drive, SharePoint, OneDrive, Slack, Jira. Also stores output guidelines. |
| **Atlassian** | `https://mcp.atlassian.com/v1/mcp` | Deep Confluence search + Jira context for Atlassian-heavy enterprises |
| **Box** | `https://mcp.box.com` | Cloud file storage — official brand docs, shared decks, and style guides often live here |
| **Microsoft 365** | `https://microsoft365.mcp.claude.com/mcp` | SharePoint, OneDrive, Outlook, Teams — enterprise document storage and email templates |
| **Figma** | `https://mcp.figma.com/mcp` | Brand design systems — color, typography, design tokens inform voice |
| **Gong** | `https://mcp.gong.io/mcp` | Enterprise conversation intelligence — sales call transcripts and analysis |
| **Granola** | `https://mcp.granola.ai/mcp` | Meeting intelligence — transcripts and notes from sales, customer, and strategy meetings |
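
These connections are declared in the plugin's `.mcp.json`, so you shouldn't need to write that file yourself. To show how the table might map onto it, this sketch prints a config built from the URLs above. The server names and the `mcpServers` / `type` / `url` layout are assumptions; check the shipped file for the exact contents.

```python
import json

# URLs come from the connector table; the server names (keys) are hypothetical.
CONNECTORS = {
    "notion": "https://mcp.notion.com/mcp",
    "atlassian": "https://mcp.atlassian.com/v1/mcp",
    "box": "https://mcp.box.com",
    "microsoft-365": "https://microsoft365.mcp.claude.com/mcp",
    "figma": "https://mcp.figma.com/mcp",
    "gong": "https://mcp.gong.io/mcp",
    "granola": "https://mcp.granola.ai/mcp",
}

# Assumption: each connector is a remote HTTP server listed under "mcpServers".
config = {
    "mcpServers": {
        name: {"type": "http", "url": url} for name, url in CONNECTORS.items()
    }
}
print(json.dumps(config, indent=2))
```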

### Native Integrations

These platforms are native Claude integrations, so there is no MCP connector to install. They become available as tools once you connect them in Claude Desktop or Cowork.

| Integration | Purpose |
|-------------|---------|
| **Google Drive** | Shared brand documents, style guides, marketing materials, Google Docs and Slides |
| **Slack** | Brand discussions, channel searches, pinned brand guidelines, informal voice patterns |

## Quick Start

1. Install the plugin and open Claude Cowork
2. Connect at least one platform (Notion is recommended because it federates across Google Drive, SharePoint, OneDrive, Slack, and Jira)
3. Run `/brand-voice:discover-brand` so Claude searches your connected knowledge bases for brand materials
4. Run `/brand-voice:generate-guidelines` to produce a durable set of guidelines from the discovery report
5. Use `/brand-voice:enforce-voice` when creating customer-facing content such as sales emails, proposals, and LinkedIn posts

If you prefer, you can point Claude at specific documents instead. Either way, Claude walks you through the process.

Brand Voice currently works at the individual level; team-wide enforcement is coming soon.

### Per-Project Settings

Copy `settings/brand-voice.local.md.example` to `.claude/brand-voice.local.md` in your project and fill in your company name, enabled platforms, and known brand material locations.
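
If you'd rather script the copy, here is a small sketch. The two relative paths come from the step above; `init_settings` and its arguments are hypothetical names, and leaving an existing settings file untouched is an assumed safety choice.

```python
import shutil
from pathlib import Path


def init_settings(plugin_dir: Path, project_dir: Path) -> Path:
    """Hypothetical helper: copy the settings template into a project."""
    template = plugin_dir / "settings" / "brand-voice.local.md.example"
    target = project_dir / ".claude" / "brand-voice.local.md"
    target.parent.mkdir(parents=True, exist_ok=True)  # create .claude/ if missing
    if not target.exists():  # assumption: never overwrite filled-in settings
        shutil.copyfile(template, target)
    return target
```

Call it with the plugin's install directory and your project root, then edit the file at the returned path.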

## File Structure

```
├── .claude-plugin/
│   └── plugin.json                              # Plugin manifest
├── .mcp.json                                    # 7 MCP server connections
├── README.md
├── agents/
│   ├── discover-brand.md                        # Autonomous platform search agent
│   ├── content-generation.md                    # Brand-aligned content creation
│   ├── conversation-analysis.md                 # Sales call transcript analysis
│   ├── document-analysis.md                     # Brand document parsing
│   └── quality-assurance.md                     # Compliance and open questions audit
├── commands/
│   ├── discover-brand.md                        # /brand-voice:discover-brand
│   ├── enforce-voice.md                         # /brand-voice:enforce-voice
│   └── generate-guidelines.md                   # /brand-voice:generate-guidelines
├── settings/
│   └── brand-voice.local.md.example             # Per-project settings template
└── skills/
    ├── discover-brand/
    │   ├── SKILL.md                             # Discovery orchestration
    │   └── references/
    │       ├── search-strategies.md             # Platform-specific query patterns
    │       └── source-ranking.md                # Ranking algorithm and categories
    ├── brand-voice-enforcement/
    │   ├── SKILL.md                             # Enforcement orchestration
    │   └── references/
    │       ├── before-after-examples.md         # Content type transformation examples
    │       └── voice-constant-tone-flexes.md    # "We Are / We Are Not" + tone matrix
    └── guideline-generation/
        ├── SKILL.md                             # Generation orchestration
        └── references/
            ├── confidence-scoring.md            # Scoring methodology
            └── guideline-template.md            # Full output template
```

## Architecture

**Skills** provide domain knowledge and orchestrate workflows. They activate automatically based on user intent.

**Agents** handle heavy autonomous work — searching platforms, analyzing documents, parsing transcripts, generating content, and validating quality.

**Commands** are explicit user entry points that trigger the skill workflows.

**Key design decisions:**
- Voice is constant, tone flexes: a clear mental model for enforcement
- The discovery agent is autonomous but accountable: it shows its work, including source provenance and conflicts
- Open questions are a feature, not a failure: every ambiguity comes with a recommendation
- Progressive disclosure: frontmatter is lean, `SKILL.md` is focused, and detail lives in `references/`
- Notion AI Search is the federated discovery engine: one API searches 8+ platforms via connected sources
- Google Drive and Slack are native Claude integrations: no MCP connector needed
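
Progressive disclosure can be pictured as three levels of context, each included only when needed. This is a sketch of the idea, not how Claude loads skills: `load_context` and its parameters are hypothetical, and it assumes each `SKILL.md` opens with a frontmatter block delimited by `---` lines.

```python
from pathlib import Path
from typing import Sequence


def load_context(
    skill_dir: Path, active: bool = False, references: Sequence[str] = ()
) -> list[str]:
    """Hypothetical loader: return only the text needed at the current level."""
    text = (skill_dir / "SKILL.md").read_text(encoding="utf-8")
    # Assumption: the file starts with "---", then frontmatter, then "---".
    _, frontmatter, body = text.split("---\n", 2)

    context = [frontmatter.strip()]  # Level 1: always included, kept lean
    if active:
        context.append(body.strip())  # Level 2: added when the skill activates
        for name in references:  # Level 3: only the requested detail files
            path = skill_dir / "references" / name
            context.append(path.read_text(encoding="utf-8").strip())
    return context
```

For example, `load_context(Path("skills/discover-brand"), active=True, references=["source-ranking.md"])` would include the ranking reference and skip `search-strategies.md`.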
