---
description: Search connected platforms for brand materials and produce a discovery report
argument-hint: "[company name or platforms to search]"
---

Discover brand materials across the user's connected enterprise platforms. Search Notion, Confluence, Google Drive, Box, SharePoint, Figma, Gong, Granola, and Slack for brand guidelines, style guides, messaging frameworks, templates, and conversation transcripts.

If $ARGUMENTS includes a company name, use it for targeted searches. If it names specific platforms, limit the search to those platforms.
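
As a rough illustration of this split, here is a minimal sketch that separates platform names from a company name. The `parse_arguments` helper and the case-insensitive name matching are assumptions for illustration only; the platform names are the ones this command searches.

```python
import re

# Platforms this command searches.
PLATFORMS = [
    "Notion", "Confluence", "Google Drive", "Box", "SharePoint",
    "Figma", "Gong", "Granola", "Slack",
]


def parse_arguments(raw):
    """Hypothetical helper: return (company, platforms); None means not given."""
    remaining = raw
    platforms = []
    for name in PLATFORMS:
        # Assumption: a platform is named as a whole word, in any letter case.
        pattern = re.compile(rf"\b{re.escape(name)}\b", re.IGNORECASE)
        if pattern.search(remaining):
            platforms.append(name)
            remaining = pattern.sub(" ", remaining)
    # Assumption: whatever is left after dropping commas is the company name.
    company = " ".join(remaining.replace(",", " ").split())
    return (company or None, platforms or None)


# "Acme Corp" is a hypothetical company name.
print(parse_arguments("Acme Corp notion, google drive"))
# prints ('Acme Corp', ['Notion', 'Google Drive'])
```

Name matching like this is ambiguous when the company shares a name with a platform (Box or Slack, for example), so treat the result as a guess to check when confirming scope with the user.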

Before doing anything else, briefly tell the user what is about to happen: the process will search their connected platforms, produce a discovery report, and then (optionally) generate brand guidelines and save them to `.claude/brand-voice-guidelines.md` in the working folder. Nothing is saved until they explicitly approve. Keep this orientation to 2-3 sentences; don't recite the full workflow.

Follow the discover-brand skill instructions to:
1. Check `.claude/brand-voice.local.md` for settings (company name, enabled platforms, search depth)
2. Validate platform coverage (stop if no document platform is connected, warn about any coverage gaps)
3. Briefly confirm scope with the user (which platforms to search, whether to include transcripts)
4. Delegate to the discover-brand agent, which runs the 4-phase search autonomously
5. Present the structured discovery report with sources, brand elements, conflicts, and open questions
6. Offer next steps: generate guidelines, resolve open questions, save report, or expand search

**Platform validation:**
- If **no platforms** are connected, stop and tell the user which MCP servers the plugin supports (Notion, Atlassian Confluence, Box, Figma, Gong, Granola, Microsoft 365) and that Google Drive and Slack are available as native Claude integrations.
- If **no document platforms** (Notion, Confluence, Google Drive, Box, Microsoft 365) are connected and only supplementary platforms such as Slack, Gong, Granola, or Figma are available, stop and tell the user: "You don't have any document storage platforms connected. Brand guidelines and style guides almost always live on Google Drive, SharePoint, Notion, Confluence, or Box. Please connect at least one before running discovery."
- If **no primary file storage** (Google Drive, Microsoft 365, Box) is connected, warn: "None of your primary file storage platforms are connected. Brand documents frequently live on these. Discovery will proceed but results may have significant gaps."
- If **only one platform** is connected, warn: "Discovery works best with 2+ platforms for cross-source validation. Results from a single platform will have lower confidence scores."
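
These four checks can be sketched as a small decision function, which makes the stop-versus-warn distinction explicit. The `validate_platforms` helper and its short message codes are hypothetical stand-ins for the user-facing messages in the list, and the sketch assumes the two warnings can both apply to the same set of platforms.

```python
# Platform groupings from the validation rules.
DOCUMENT_PLATFORMS = {"Notion", "Confluence", "Google Drive", "Box", "Microsoft 365"}
PRIMARY_STORAGE = {"Google Drive", "Microsoft 365", "Box"}


def validate_platforms(connected):
    """Hypothetical helper: return (proceed, codes); the codes are placeholders."""
    connected = set(connected)
    if not connected:
        # Nothing connected also means no document platform, so stop.
        return False, ["list_supported_platforms"]
    if not connected & DOCUMENT_PLATFORMS:
        # Only supplementary platforms (Slack, Gong, Granola, Figma).
        return False, ["no_document_platforms"]

    # Assumption: warnings accumulate instead of ending at the first match.
    warnings = []
    if not connected & PRIMARY_STORAGE:
        warnings.append("no_primary_storage")
    if len(connected) == 1:
        warnings.append("single_platform")
    return True, warnings


print(validate_platforms(["Slack", "Gong"]))
# prints (False, ['no_document_platforms'])
print(validate_platforms(["Notion"]))
# prints (True, ['no_primary_storage', 'single_platform'])
```

The stop conditions run first so that a user with only Slack connected is asked to connect a document platform instead of getting the single-platform warning.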
