---
description: Apply brand guidelines to content creation
argument-hint: "<content request>"
---

**MANDATORY FIRST STEP: do this before anything else, including loading guidelines or processing the content request.** Check whether the user has a working folder selected for this session. If there is no working folder, stop and warn the user: "You don't have a working folder selected. Without one, I can't load saved guidelines from a previous session, and any guidelines generated in this conversation won't be saved for future sessions either. Please select a working folder and re-run this command. If you'd like to proceed anyway (guidelines will only be usable in this session), let me know." Wait for the user to confirm before continuing.

Load the user's brand guidelines and apply them to the content request provided in $ARGUMENTS.

Look for brand guidelines in this order, stopping at the first source that has them:
1. Session context: check whether guidelines were generated earlier in this conversation.
2. Local guidelines file: check for `.claude/brand-voice-guidelines.md` inside the user's working folder. Resolve the path against that folder; do NOT use a path relative to the agent's current working directory (in Cowork, the agent runs from a plugin cache directory). If no working folder is set, skip this step.
3. If neither source has guidelines, ask the user to run `/brand-voice:discover-brand` or `/brand-voice:generate-guidelines`, or to paste guidelines directly.
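
The lookup order above can be sketched in Python to make the precedence and the path handling concrete. This is a minimal illustration, not code the plugin runs: the function `find_guidelines`, its parameters, and the absolute-path check are hypothetical; only the file location `.claude/brand-voice-guidelines.md` comes from the steps above.

```python
from pathlib import Path
from typing import Optional

# Location of the saved guidelines, relative to the user's working folder.
GUIDELINES_FILE = Path(".claude") / "brand-voice-guidelines.md"


# Hypothetical helper: the name and signature are illustrative assumptions.
def find_guidelines(
    session_guidelines: Optional[str],
    working_folder: Optional[Path],
) -> Optional[str]:
    """Return guideline text from the first source that has it, else None."""
    # Step 1: guidelines generated earlier in the conversation take priority.
    if session_guidelines:
        return session_guidelines

    # Step 2: the saved file, skipped when no working folder is set.
    if working_folder is not None:
        # Assumption: reject relative folders, since they would resolve
        # against the agent's current working directory.
        if not working_folder.is_absolute():
            raise ValueError("working_folder must be an absolute path")
        candidate = working_folder / GUIDELINES_FILE
        if candidate.is_file():
            return candidate.read_text(encoding="utf-8")

    # Step 3: nothing found, so the caller should ask the user.
    return None
```

Joining the file path onto an absolute working folder keeps the lookup out of the plugin cache directory, and a `None` result maps to step 3.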

Once guidelines are loaded, follow the brand-voice-enforcement skill instructions to:
1. Analyze the content request (type, audience, key messages, requirements)
2. Apply voice constants ("We Are / We Are Not") and flex tone for context (formality, energy, technical depth)
3. Generate content that follows the voice, tone, messaging, and terminology guidelines
4. Validate the output against the brand's do's and don'ts
5. Present the content with a brief explanation of the brand choices made
6. Note any open questions in the guidelines that affect this content
7. Offer to refine based on feedback
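
Part of step 4 can be checked mechanically if the guidelines list terms to avoid. A minimal sketch, assuming the don'ts have been reduced to a mapping from avoided term to preferred term; the function `find_avoided_terms` and the sample terms are hypothetical and do not come from any real guidelines.

```python
import re


# Hypothetical helper: the name and signature are illustrative assumptions.
def find_avoided_terms(
    draft: str, avoided: dict[str, str]
) -> list[tuple[str, str]]:
    """Return (avoided, preferred) pairs for each avoided term in the draft."""
    hits = []
    for term, preferred in avoided.items():
        # Case-insensitive match that ignores the term inside longer words.
        pattern = rf"(?<!\w){re.escape(term)}(?!\w)"
        if re.search(pattern, draft, flags=re.IGNORECASE):
            hits.append((term, preferred))
    return hits


# Hypothetical terminology rules, for illustration only.
avoided = {"utilize": "use", "cheap": "affordable"}
print(find_avoided_terms("Teams utilize our dashboard daily.", avoided))
# prints [('utilize', 'use')]
```

A check like this only catches exact terminology. Voice and tone still need a judgment pass against the "We Are / We Are Not" constants.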
