---
description: Generate brand voice guidelines from documents, transcripts, discovery reports, or any combination
argument-hint: "<sources: documents, transcripts, or a description of what you have>"
---

**MANDATORY FIRST STEP — do this before anything else, including reading sources or processing arguments.** Check whether the user has a working folder selected for this session. You must verify this before starting any guideline generation work. If there is no working folder, stop and warn the user: "You don't have a working folder selected. Without one, I can't save guidelines to a file — they'll only exist in this conversation and won't persist to future sessions. Please select a working folder and re-run this command. If you'd like to proceed anyway, let me know."  Wait for the user to confirm before continuing.

Generate comprehensive, LLM-ready brand voice guidelines from whatever sources the user provides: brand documents, conversation transcripts, a discovery report from `/brand-voice:discover-brand`, or direct input.

Process the sources specified in $ARGUMENTS. If none are specified:
1. Check whether a discovery report was generated in this session
2. Check `.claude/brand-voice.local.md` for known brand material locations
3. Check connected platforms (Notion, Confluence, Google Drive, Box, SharePoint, Gong) for existing materials
4. If nothing is available, suggest running `/brand-voice:discover-brand` first
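
The source lookup above can be sketched as a small function that prefers explicit arguments and otherwise falls back to the three checks in order. This is a minimal sketch that combines the results of all three checks. The names `resolve_sources`, `Lookup`, and `FALLBACK_HINT`, the stub lookups, and the sample file names are hypothetical.

```python
from typing import Callable, Optional

# Hypothetical type: a lookup returns source identifiers, or an empty list.
Lookup = Callable[[], list[str]]

FALLBACK_HINT = "No sources found. Run /brand-voice:discover-brand first."


def resolve_sources(
    arguments: list[str], lookups: list[Lookup]
) -> tuple[list[str], Optional[str]]:
    """Return (sources, hint); hint is set only when nothing was found."""
    # Explicit arguments win, so the fallback lookups are never called.
    if arguments:
        return list(arguments), None

    # Combine every lookup's results, in order, without duplicates.
    sources: list[str] = []
    for lookup in lookups:
        for source in lookup():
            if source not in sources:
                sources.append(source)

    if not sources:
        return [], FALLBACK_HINT
    return sources, None


# Hypothetical stubs for the session report, local config, and platform checks.
stub_lookups: list[Lookup] = [
    lambda: [],
    lambda: ["style-guide.pdf"],
    lambda: ["style-guide.pdf", "sales-call-transcript"],
]

sources, hint = resolve_sources([], stub_lookups)
print(sources, hint)  # ['style-guide.pdf', 'sales-call-transcript'] None
```

Keeping the order of the checks means that sources found earlier (such as a discovery report from this session) appear first in the result.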

Follow the guideline-generation skill instructions to:
1. Identify and classify all available sources (discovery report, documents, transcripts)
2. Delegate to the document-analysis and conversation-analysis agents as needed
3. Synthesize the findings into unified guidelines with a "We Are / We Are Not" table and a tone-by-context matrix
4. Assign a confidence score to each section
5. Surface each ambiguity as an open question, with an agent recommendation
6. Present key findings and offer next steps
7. Save the guidelines to `.claude/brand-voice-guidelines.md` inside the user's working folder, archiving any existing file first. Do NOT use a path relative to the agent's current working directory: in Cowork, the agent runs from a plugin cache directory, not the user's project.
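
The save step (step 7) can be sketched as follows, showing both the archive-first rule and the rule against paths relative to the current directory. This is a minimal sketch, assuming the working folder is available as an absolute path. The function name `save_guidelines` is hypothetical; the target path comes from the steps above, and the dated archive file name comes from the guideline-generation skill.

```python
import tempfile
from datetime import date
from pathlib import Path


def save_guidelines(working_folder: Path, content: str) -> Path:
    """Archive any existing guidelines file, then write the new one."""
    # A relative path would resolve against the plugin cache directory in Cowork.
    if not working_folder.is_absolute():
        raise ValueError("working_folder must be an absolute path")

    target = working_folder / ".claude" / "brand-voice-guidelines.md"
    target.parent.mkdir(parents=True, exist_ok=True)

    if target.exists():
        # Archive name: brand-voice-guidelines-YYYY-MM-DD.md, using today's date.
        stamp = date.today().strftime("%Y-%m-%d")
        archive = target.with_name(f"{target.stem}-{stamp}.md")
        target.rename(archive)

    target.write_text(content, encoding="utf-8")
    return target


# Demo in a temporary folder standing in for the user's working folder.
with tempfile.TemporaryDirectory() as tmp:
    folder = Path(tmp).resolve()
    save_guidelines(folder, "version 1")
    saved = save_guidelines(folder, "version 2")
    current = saved.read_text(encoding="utf-8")
    archived = [
        p.read_text(encoding="utf-8")
        for p in saved.parent.glob("brand-voice-guidelines-*.md")
    ]

print(current, archived)  # version 2 ['version 1']
```

Rejecting a relative path makes the mistake fail loudly instead of silently writing the file somewhere the user will not find it.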

Once the guidelines are saved in the working folder, `/brand-voice:enforce-voice` can find them automatically in future sessions.

Supported document formats: PDF, PowerPoint, Word, Markdown, plain text.
Supported transcript sources: Gong (MCP), Granola (MCP), Notion meeting notes, manual uploads.
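
One way to apply these lists when classifying sources is to check where a source came from before looking at its file type, since a transcript may also arrive as a plain text or Markdown file. This is a minimal sketch: the function `classify_source`, the origin labels, and the sample names are all hypothetical.

```python
from pathlib import PurePath

# Extensions for PDF, PowerPoint, Word, Markdown, and plain text.
DOCUMENT_EXTENSIONS = {".pdf", ".pptx", ".docx", ".md", ".txt"}

# Hypothetical labels for Gong, Granola, Notion meeting notes, and manual uploads.
TRANSCRIPT_ORIGINS = {"gong", "granola", "notion-meeting-notes", "transcript-upload"}


def classify_source(name: str, origin: str = "file") -> str:
    """Return 'transcript', 'document', or 'unsupported'."""
    # Origin is checked first so an uploaded .txt transcript is not treated as a document.
    if origin in TRANSCRIPT_ORIGINS:
        return "transcript"
    if PurePath(name).suffix.lower() in DOCUMENT_EXTENSIONS:
        return "document"
    return "unsupported"


print(classify_source("Brand-Deck.PPTX"))                   # document
print(classify_source("call.txt", "transcript-upload"))     # transcript
print(classify_source("logo.png"))                          # unsupported
```

Documents would then go to the document-analysis agent and transcripts to the conversation-analysis agent.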
