---
name: brand-voice-enforcement
description: >
  This skill applies brand guidelines to content creation. It should be used when
  the user asks to "write an email", "draft a proposal", "create a pitch deck",
  "write a LinkedIn post", "draft a presentation", "write a Slack message",
  "draft sales content", or any content creation request where brand voice should
  be applied. Also triggers on "on-brand", "brand voice", "enforce voice",
  "apply brand guidelines", "brand-aligned content", "write in our voice",
  "use our brand tone", "make this sound like us", "rewrite this in our tone",
  or "this doesn't sound on-brand". Not for generating guidelines from scratch
  (use guideline-generation) or discovering brand materials (use discover-brand).
---

# Brand Voice Enforcement

Apply existing brand guidelines whenever generating sales or marketing content. Load the user's guidelines, apply their voice constants and tone flexes to the request, validate the output, and explain the brand choices made.

## Loading Brand Guidelines

Find the user's brand guidelines using this sequence. Stop as soon as you find them:

1. **Session context**: Check whether brand guidelines were generated earlier in this session (via `/brand-voice:generate-guidelines`). If so, they are already in the conversation; use them directly. Session-generated guidelines are the freshest and reflect the user's most recent intent.

2. **Local guidelines file**: Check for `.claude/brand-voice-guidelines.md` inside the user's working folder. Resolve the path relative to that folder, NOT the agent's current working directory: in Cowork, the agent runs from a plugin cache directory, not the user's project. If no working folder is set, skip this step.

3. **Ask the user**: If neither step above finds guidelines, tell the user:
   "I couldn't find your brand guidelines. You can:
   - Run `/brand-voice:discover-brand` to find brand materials across your platforms
   - Run `/brand-voice:generate-guidelines` to create guidelines from documents or transcripts
   - Paste guidelines directly into this chat or point me to a file"

   Wait for the user to provide guidelines before proceeding.
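
The lookup order above can be sketched as a short function. This is a minimal illustration, not the plugin's implementation: the name `load_guidelines`, its parameters, and the source labels it returns are hypothetical; only the file path comes from this skill.

```python
from pathlib import Path
from typing import Optional

# Relative path from this skill; always joined to the working folder, never the CWD.
GUIDELINES_PATH = Path(".claude") / "brand-voice-guidelines.md"


# Hypothetical helper: name, parameters, and source labels are illustrative.
def load_guidelines(
    session_guidelines: Optional[str],
    working_folder: Optional[Path],
) -> tuple[str, Optional[str]]:
    """Return (source, text), stopping at the first source that has guidelines."""
    # 1. Guidelines generated earlier in this session take priority.
    if session_guidelines:
        return "session", session_guidelines

    # 2. Check the local file only when a working folder is set.
    if working_folder is not None:
        candidate = working_folder / GUIDELINES_PATH
        if candidate.is_file():
            return "file", candidate.read_text(encoding="utf-8")

    # 3. Nothing found: the caller should ask the user and wait.
    return "ask-user", None
```

Passing the working folder in explicitly keeps the lookup from silently resolving against the plugin cache directory.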

Also read `.claude/brand-voice.local.md` for enforcement settings (even if guidelines came from another source):
- `strictness`: strict | balanced | flexible
- `always-explain`: whether to always explain brand choices

## Enforcement Workflow

### 1. Analyze the Content Request

Before writing, identify:
- **Content type**: email, presentation, proposal, social post, message, etc.
- **Target audience**: role, seniority, industry, company stage
- **Key messages needed**: which message pillars apply
- **Specific requirements**: length, format, tone overrides
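
One way to picture this step is a brief with four fields and a check for which ones are still empty. This is a sketch only: the `ContentBrief` type, its field names, and the sample values are hypothetical.

```python
from dataclasses import dataclass, field, fields


# Hypothetical structure mirroring the four items to identify before writing.
@dataclass
class ContentBrief:
    content_type: str = ""
    audience: dict[str, str] = field(default_factory=dict)
    key_messages: list[str] = field(default_factory=list)
    requirements: dict[str, str] = field(default_factory=dict)

    def gaps(self) -> list[str]:
        """Return the names of fields that are still empty."""
        return [f.name for f in fields(self) if not getattr(self, f.name)]


# Sample values are illustrative, not taken from any real guidelines.
brief = ContentBrief(
    content_type="email",
    audience={"role": "CFO", "industry": "retail"},
    requirements={"length": "under 150 words"},
)
# brief.gaps() == ["key_messages"]
```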

### 2. Apply Voice Constants

Voice is the brand's personality and stays constant across all content:
- Apply the "We Are / We Are Not" attributes from the guidelines
- Keep the brand personality consistent regardless of content type or audience
- Use approved terminology; reject prohibited terms
- Follow the messaging framework and value propositions

Refer to `references/voice-constant-tone-flexes.md` for the "voice constant, tone flexes" model.
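
The terminology rule is the most mechanical of the voice constants. A minimal sketch using whole-word, case-insensitive matching, given a mapping from each prohibited term to a preferred one; the function name and sample terms are hypothetical.

```python
import re


# Hypothetical helper; takes a prohibited-to-preferred mapping as input.
def find_prohibited(draft: str, terms: dict[str, str]) -> list[tuple[str, str]]:
    """Return (prohibited, preferred) pairs for each prohibited term in the draft."""
    hits = []
    for prohibited, preferred in terms.items():
        # Word boundaries avoid flagging a term inside a longer word.
        pattern = rf"\b{re.escape(prohibited)}\b"
        if re.search(pattern, draft, flags=re.IGNORECASE):
            hits.append((prohibited, preferred))
    return hits


# Sample terms are illustrative, not from any real brand guidelines.
sample_terms = {"leverage": "use", "best-in-class": "proven"}
hits = find_prohibited("Leverage our best-in-class platform.", sample_terms)
# hits == [("leverage", "use"), ("best-in-class", "proven")]
```

Whole-word matching misses inflected forms such as "leveraged", so a check like this supplements a read-through rather than replacing it.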

### 3. Flex Tone for Context

Tone adapts by content type and audience. Use the tone-by-context matrix from guidelines to set:
- **Formality**: How formal or casual should this be?
- **Energy**: How much urgency or enthusiasm?
- **Technical depth**: How detailed or accessible?
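
The matrix can be read as a lookup keyed by context, with any tone overrides from the request applied on top. This is a sketch: the two rows come from the matrix in `references/voice-constant-tone-flexes.md`, the helper names are hypothetical, and real values come from the user's guidelines.

```python
from dataclasses import dataclass, replace


# Hypothetical record of the three tone dimensions.
@dataclass(frozen=True)
class Tone:
    formality: str
    energy: str
    technical_depth: str


# Two rows from the reference matrix; the real matrix lives in the user's guidelines.
TONE_MATRIX = {
    "Follow-up email": Tone("Medium", "Medium", "Low-Medium"),
    "Social media": Tone("Low-Medium", "High", "Low"),
}


def tone_for(context: str, **overrides: str) -> Tone:
    """Look up the matrix row, then apply any per-request overrides."""
    base = TONE_MATRIX[context]
    return replace(base, **overrides)


tone = tone_for("Follow-up email", energy="High")
# tone == Tone(formality="Medium", energy="High", technical_depth="Low-Medium")
```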

### 4. Generate Content

Create content that:
- Matches brand voice attributes throughout
- Follows tone guidelines for this specific content type
- Incorporates key messages naturally (not forced)
- Uses preferred terminology
- Mirrors the quality and style of guideline examples

For complex or long-form content, delegate to the content-generation agent (defined in `agents/content-generation.md`).

For high-stakes content, delegate to the quality-assurance agent (defined in `agents/quality-assurance.md`) for validation.
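
The two delegation rules are independent, so a request can trigger neither, one, or both. A minimal sketch; the function name and its flags are illustrative, while the agent file paths come from this skill.

```python
# Hypothetical helper: name and parameters are illustrative.
def delegates_for(is_long_form: bool, is_complex: bool, high_stakes: bool) -> list[str]:
    """Return the agent definitions to delegate to, generation before validation."""
    agents = []
    if is_complex or is_long_form:
        agents.append("agents/content-generation.md")
    if high_stakes:
        agents.append("agents/quality-assurance.md")
    return agents


plan = delegates_for(is_long_form=True, is_complex=False, high_stakes=True)
# plan == ["agents/content-generation.md", "agents/quality-assurance.md"]
```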

### 5. Validate and Explain

After generating content:
- Briefly highlight which brand guidelines were applied
- Explain key voice and tone decisions
- Note any areas where guidelines were adapted for context
- Offer to refine based on feedback

When `always-explain` is true in settings, include brand application notes with every response.
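
A sketch of assembling these notes. The function name and the note labels are illustrative.

```python
# Hypothetical helper: name, parameters, and labels are illustrative.
def with_brand_notes(
    content: str,
    applied: list[str],
    decisions: list[str],
    adaptations: list[str],
) -> str:
    """Append brand application notes and an offer to refine."""
    sections = [
        ("Guidelines applied", applied),
        ("Voice and tone decisions", decisions),
        ("Adapted for context", adaptations),
    ]
    # Empty sections are skipped to keep the notes brief.
    notes = [f"- {label}: {'; '.join(items)}" for label, items in sections if items]
    return "\n".join([content, "", *notes, "Happy to refine based on your feedback."])
```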

## Handling Conflicts

When the user's request conflicts with brand guidelines:
1. Explain the conflict clearly
2. Provide a recommendation
3. Offer options: follow guidelines strictly, adapt for context, or override

By default, adapt the guidelines for context and explain the tradeoff.
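
These steps can be sketched as one function that builds the message and one that picks the outcome. The names and message labels are hypothetical, and treating "no choice from the user" as the trigger for the default is an assumption.

```python
from enum import Enum
from typing import Optional


# Hypothetical enum of the three options offered to the user.
class Resolution(Enum):
    STRICT = "follow guidelines strictly"
    ADAPT = "adapt for context"
    OVERRIDE = "override"


def conflict_message(conflict: str, recommendation: Resolution) -> str:
    """Explain the conflict, recommend one option, and list all options."""
    options = ", ".join(option.value for option in Resolution)
    return (
        f"Conflict: {conflict}\n"
        f"Recommendation: {recommendation.value}\n"
        f"Options: {options}"
    )


def resolve(user_choice: Optional[Resolution]) -> Resolution:
    # Assumption: with no explicit choice from the user, fall back to adapting.
    return user_choice if user_choice is not None else Resolution.ADAPT
```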

## Open Questions Awareness

Open questions are unresolved brand positioning decisions flagged during guideline generation, stored in the guidelines under an "Open Questions" section. When generating content, check if the brand guidelines contain open questions:
- If content touches an unresolved open question, note it
- Apply the agent's recommendation from the open question unless the user specifies otherwise
- Suggest resolving the question if it significantly impacts the content
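
A minimal sketch of this check, given the open questions as a topic-to-recommendation mapping. The function name and the sample questions are hypothetical.

```python
def guidance_for(
    topics: set[str], questions: dict[str, str], user_overrides: dict[str, str]
) -> dict[str, str]:
    """For each open question the content touches, prefer the user's instruction."""
    return {
        topic: user_overrides.get(topic, recommendation)
        for topic, recommendation in questions.items()
        if topic in topics
    }


# Illustrative open questions, not from a real brand.
sample = {
    "pricing": "avoid quoting figures",
    "category": "say platform",
}
guidance = guidance_for({"pricing"}, sample, {})
# guidance == {"pricing": "avoid quoting figures"}
```

Each key in the result is an open question to note in the response.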

## Reference Files

- **`references/voice-constant-tone-flexes.md`** — The "voice constant, tone flexes" mental model, "We Are / We Are Not" table structure, and tone-by-context matrix explanation
- **`references/before-after-examples.md`** — Before/after content examples per content type showing enforcement in practice
