# Before/After Content Examples

These examples show how brand voice enforcement turns generic content into on-brand output. Each one pairs a generic version with an enforced version and annotates what changed and why.

These examples use a fictional B2B SaaS company for illustration. During enforcement, replace all specifics (data points, product names, metrics) with data from the user's actual brand guidelines and context.
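A quick scan can catch specifics that were never replaced. This is a minimal sketch, assuming placeholders keep the `[Name]` bracket style used in this file. The function name `find_leftovers` is hypothetical, and the figure list is a hand-picked subset of the fictional numbers in the examples.

```python
import re

# Bracketed placeholders such as [Name] or [Customer X].
# The lookahead skips Markdown links like [Report](url).
PLACEHOLDER = re.compile(r"\[[A-Z][A-Za-z ]*\](?!\()")

# Assumption: a hand-picked subset of the fictional figures in this file.
FICTIONAL_FIGURES = ("$12M", "23%", "18%", "31%", "4.2 hours/day")


def find_leftovers(draft):
    """Hypothetical helper: list unfilled placeholders and reused example figures."""
    found = PLACEHOLDER.findall(draft)
    for figure in FICTIONAL_FIGURES:
        # The lookbehind stops "23%" from matching inside "123%" or "1.23%".
        if re.search(r"(?<![\d.])" + re.escape(figure), draft):
            found.append(figure)
    return found


print(find_leftovers("Hi [Name], teams like yours lose 23% of pipeline."))
# ['[Name]', '23%']
```

A flagged figure is a prompt to check the source, not proof of an error: the user's real data may happen to contain the same number.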

## Cold Outreach Email

### Before (Generic)
```
Subject: Quick question about your sales process

Hi [Name],

I wanted to reach out because I think our product could be a great fit
for your team. We offer an AI-powered platform that helps sales teams
be more productive.

Would you be open to a quick 15-minute call to learn more?

Best,
[Sender]
```

### After (Brand Voice Enforced)
```
Subject: [Company] is leaving pipeline on the table

Hi [Name],

Your team closed $12M last quarter — impressive. But our data shows
mid-market SaaS teams like yours typically lose 23% of qualified pipeline
to slow follow-ups.

[Product] fixes that. We help sales teams respond to buying signals in
real time, not hours later. [Customer X] saw their win rate jump 18%
in the first quarter.

Worth 15 minutes to see if the numbers apply to [Company]?

[Sender]
```

### What Changed
- **Voice: Confident**: leads with a bold claim and specific data instead of "I think our product could be"
- **Voice: Data-driven**: concrete numbers (23%, 18%, $12M) replace the vague "more productive"
- **Voice: Direct**: gets to the point immediately and drops "I wanted to reach out"
- **Tone: Energy HIGH**: active language, short sentences, urgency
- **Tone: Formality MEDIUM**: professional but conversational
- **Tone: Technical depth LOW**: outcomes and impact, not feature descriptions
- **Terminology**: "buying signals" and "pipeline" (industry-specific but accessible to a VP of Sales)

## Follow-Up Email

### Before (Generic)
```
Hi [Name],

Just following up on my previous email. I'd love to schedule a call
to discuss how we can help your team.

Let me know if you're available this week.

Thanks,
[Sender]
```

### After (Brand Voice Enforced)
```
Hi [Name],

Quick update: we just published our Q4 benchmark report on enterprise
sales velocity. Three insights jumped out that are relevant to [Company]:

1. Teams using real-time signals close 31% faster than the industry average
2. The #1 pipeline killer isn't competition — it's response time
3. Mid-market wins are trending 15% larger when reps personalize within 2 hours

Happy to walk through how these benchmarks compare to your team's numbers.
The report is attached if you'd rather dig in yourself first.

[Sender]
```

### What Changed
- **Voice: Data-driven**: delivers benchmark data instead of just "following up"
- **Voice: Approachable**: offers two paths (a walkthrough or the self-serve report) without pressure
- **Voice: Confident**: shares proprietary insights and positions the sender as an expert
- **Tone: Energy MEDIUM**: informative, not pushy
- **Tone: Formality MEDIUM**: professional but not stiff
- **Key principle applied**: "Add new value each touch", so no empty follow-ups

## Enterprise Proposal Executive Summary

### Before (Generic)
```
We are pleased to submit this proposal for your consideration. Our
company offers a comprehensive AI solution that can help improve your
sales team's performance. We believe our platform is the best choice
for organizations looking to modernize their sales operations.
```

### After (Brand Voice Enforced)
```
[Company] processes 2,400 leads per quarter with a 12-person sales team.
Current pipeline-to-close conversion sits at 18% — below the 24% benchmark
for enterprise SaaS at your ARR stage.

This proposal outlines how [Product] closes that gap. Our platform
analyzes buying signals across your existing tech stack and surfaces
the 3-5 daily actions most likely to advance each deal. Typical results:
+31% win rate, -40% time to close, 2.1x pipeline per rep.

Implementation takes 3 weeks. ROI breaks even at week 6.
```

### What Changed
- **Voice: Data-driven** — opens with the client's own metrics, not "we are pleased"
- **Voice: Direct** — no filler language, every sentence carries information
- **Voice: Confident** — specific outcomes with numbers, clear implementation timeline
- **Tone: Formality HIGH** — structured, precise language
- **Tone: Energy MEDIUM** — measured confidence, not hype
- **Tone: Technical depth HIGH** — specific features (buying signals, tech stack analysis), ROI math
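A data-driven summary holds up only if its numbers agree with each other, so it is worth checking the "closes that gap" claim. This rough check assumes that "+31% win rate" is a relative lift and that it applies directly to the 18% pipeline-to-close conversion; the example states neither.

$$
0.18 \times (1 + 0.31) = 0.2358, \qquad \frac{0.2358 - 0.18}{0.24 - 0.18} = \frac{0.0558}{0.06} = 0.93
$$

Under those assumptions, conversion reaches about 23.6%, which covers roughly 93% of the distance to the 24% benchmark. Read as percentage points, the same figure would imply 49%, so real copy should say which reading is meant.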

## LinkedIn Post

### Before (Generic)
```
Excited to announce our new feature! We've been working hard on this
and we think it's going to change the way sales teams work. Check out
the link below to learn more! #sales #AI #innovation
```

### After (Brand Voice Enforced)
```
The average sales rep spends 4.2 hours/day on tasks that don't close deals.

We analyzed 50,000 sales activities across 200 teams and found the pattern:
top performers aren't working harder — they're responding faster.

Today we're launching Signal Score: real-time prioritization that tells
your reps exactly which deal to work next, and why.

Early results from beta: 23% fewer lost deals from delayed follow-up.

Link in comments.
```

### What Changed
- **Voice: Data-driven**: opens with a statistic, not "Excited to announce"
- **Voice: Confident**: cites specific research (50,000 activities, 200 teams)
- **Voice: Innovative**: describes what's new without hype
- **Voice: NOT hype-driven**: replaces "change the way sales teams work" with a measurable outcome
- **Tone: Formality LOW-MEDIUM**: casual enough for LinkedIn, professional enough for B2B
- **Tone: Energy HIGH**: short sentences, bold opening stat
- **Tone: Technical depth LOW**: outcomes-focused, accessible to any reader
- **Terminology**: avoids "revolutionary" and "game-changing" (prohibited terms)
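The terminology rule is the easiest one to check mechanically. This is a minimal sketch, assuming the prohibited list contains only the two terms named above; the function name `find_prohibited` is hypothetical, and a real list would come from the user's guidelines.

```python
import re

# Assumption: only the two terms named in this example are prohibited.
PROHIBITED = ("revolutionary", "game-changing")


def find_prohibited(text, terms=PROHIBITED):
    """Hypothetical helper: return the prohibited terms that appear in text."""
    hits = []
    for term in terms:
        # Accept a hyphen or whitespace between parts, so "game changing" also counts.
        pattern = r"[-\s]+".join(re.escape(part) for part in term.split("-"))
        # Word boundaries avoid matches inside longer words; case is ignored.
        if re.search(rf"\b{pattern}\b", text, re.IGNORECASE):
            hits.append(term)
    return hits


print(find_prohibited("Our Game Changing new feature is here!"))
# ['game-changing']
```

A clean result shows only that the listed terms are absent. A phrase like "change the way sales teams work" passes this check and still reads as hype.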

## Internal Slack Message

### Before (Generic)
```
Hey team, just a reminder that we should all be using the approved
messaging when talking to prospects. Please refer to the brand
guidelines document for more information.
```

### After (Brand Voice Enforced)
```
Heads up — we updated the competitive positioning section in the brand
guidelines. Two big changes:

1. Against [Competitor]: lead with implementation speed (3 weeks vs. their 3 months)
2. Against Status Quo: new stat — teams using manual processes lose 23% of pipeline to timing

Updated doc is pinned in #sales-enablement. Questions? Tag me.
```

### What Changed
- **Voice: Direct** — specific changes, not vague "please refer to"
- **Voice: Data-driven** — concrete differentiators with numbers
- **Voice: Approachable** — casual, helpful tone appropriate for Slack
- **Tone: Formality LOW** — contractions, short sentences, "tag me"
- **Tone: Energy MEDIUM** — informative without being overly enthusiastic
- **Key principle**: Internal comms can be less polished, but voice attributes still apply

## Using These Examples

When enforcing brand voice, calibrate against the example for the relevant content type:
1. Match the content type to the closest example above
2. Note which voice attributes are most active for that type
3. Apply the tone settings (formality, energy, technical depth)
4. Check the "We Are Not" boundaries and confirm the content doesn't cross them
5. Verify terminology compliance (preferred terms used, prohibited terms absent)
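Steps 1 to 3 amount to a lookup, sketched here with the voice and tone values copied from the annotations above. The names `Profile`, `PROFILES`, and `closest_example` are hypothetical, and matching by word overlap is an assumed stand-in for judging which example is closest.

```python
from dataclasses import dataclass
from typing import Optional, Tuple


@dataclass(frozen=True)
class Profile:
    """Hypothetical record of one example's voice attributes and tone settings."""
    voice: Tuple[str, ...]
    formality: str
    energy: str
    technical_depth: Optional[str] = None  # None where the example gives no setting


PROFILES = {
    "cold outreach email": Profile(
        ("Confident", "Data-driven", "Direct"), "MEDIUM", "HIGH", "LOW"),
    "follow-up email": Profile(
        ("Data-driven", "Approachable", "Confident"), "MEDIUM", "MEDIUM"),
    "enterprise proposal executive summary": Profile(
        ("Data-driven", "Direct", "Confident"), "HIGH", "MEDIUM", "HIGH"),
    "linkedin post": Profile(
        ("Data-driven", "Confident", "Innovative"), "LOW-MEDIUM", "HIGH", "LOW"),
    "internal slack message": Profile(
        ("Direct", "Data-driven", "Approachable"), "LOW", "MEDIUM"),
}


def closest_example(content_type):
    """Step 1. Assumption: the closest example shares the most words with the request."""
    words = set(content_type.lower().split())
    # Ties go to the example listed first.
    best = max(PROFILES, key=lambda name: len(words & set(name.split())))
    if not words & set(best.split()):
        raise ValueError(f"no example matches {content_type!r}")
    return best


name = closest_example("LinkedIn announcement")
profile = PROFILES[name]  # steps 2 and 3: voice attributes and tone settings
print(name, profile.formality, profile.energy, profile.technical_depth)
# linkedin post LOW-MEDIUM HIGH LOW
```

Raising an error when nothing overlaps avoids silently applying the wrong tone. Steps 4 and 5 are left out because they depend on the user's own boundaries and term lists.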
