# Voice Constant, Tone Flexes

The core mental model for brand voice enforcement: voice is constant, tone flexes by context.

## The Distinction

**Voice** is WHO the brand is: its personality, values, and identity. It stays the same across every channel, audience, and content type. Think of it as the brand's character.

**Tone** is HOW the brand speaks in a given moment: its formality, energy, and technical depth. It adapts to context, the way a person speaks differently to a friend, a CEO, or a large audience.

## Voice Constants: "We Are / We Are Not"

The "We Are / We Are Not" table is the anchor of brand voice. It defines the brand's personality as paired attributes: each row states what the brand IS and the boundary it should never cross.

### Structure

The table below is an illustrative example. During enforcement, use the "We Are / We Are Not" table from the user's own brand guidelines.

| We Are | We Are Not |
|--------|------------|
| **Confident**: we know our product and stand behind it | **Arrogant**: we never talk down to prospects or dismiss alternatives |
| **Approachable**: we make complex topics feel manageable | **Casual or sloppy**: approachable doesn't mean unprofessional |
| **Direct**: we get to the point quickly and clearly | **Blunt or aggressive**: directness includes empathy |
| **Data-driven**: we support claims with evidence | **Dry or academic**: we use data to tell stories, not to lecture |
| **Innovative**: we push boundaries and challenge the status quo | **Hype-driven**: we show real innovation, not buzzwords |
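
Because enforcement reads this table from the user's own guidelines, it can help to load the rows as data. The following is a minimal sketch, assuming a two-column Markdown table in which each cell bolds its attribute name. `VoicePair` and `parse_voice_table` are hypothetical names, and guidelines in another layout would need a different parser.

```python
import re
from dataclasses import dataclass


# Hypothetical type. Frozen because voice is constant.
@dataclass(frozen=True)
class VoicePair:
    we_are: str
    we_are_not: str


# Assumption: the attribute name is the first bold span in each cell.
BOLD = re.compile(r"\*\*(.+?)\*\*")


def parse_voice_table(markdown: str) -> list[VoicePair]:
    """Hypothetical helper: extract (attribute, boundary) pairs from a table."""
    pairs = []
    for line in markdown.splitlines():
        cells = line.strip().strip("|").split("|")
        if len(cells) != 2:
            continue  # not a two-column row
        left, right = (BOLD.search(cell) for cell in cells)
        if left and right:  # header and separator rows have no bold span
            pairs.append(VoicePair(left.group(1), right.group(1)))
    return pairs


TABLE = """
| We Are | We Are Not |
|--------|------------|
| **Confident**: we stand behind it | **Arrogant**: we never talk down |
| **Direct**: we get to the point | **Blunt or aggressive**: includes empathy |
"""

for pair in parse_voice_table(TABLE):
    print(f"{pair.we_are} / {pair.we_are_not}")
# Confident / Arrogant
# Direct / Blunt or aggressive
```

Storing each attribute with its boundary keeps the pairing intact, so a check for "Direct" always has "Blunt or aggressive" beside it.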

### How to Use During Enforcement

For every piece of content:
1. Check each "We Are" attribute: does the content reflect it?
2. Check each "We Are Not" boundary: does the content avoid crossing it?
3. If a boundary is crossed, revise the specific passage that crosses it.
4. If an attribute is missing, find a natural place to express it.

Not every attribute needs to appear in every piece of content. Prioritize the 2-3 most relevant attributes for the content type and audience.
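
The four steps and the 2-3 attribute priority can be sketched as one review pass. This is a minimal sketch, assuming that every boundary is checked but only prioritized attributes are flagged as missing. `review`, `shows`, and the keyword cues are hypothetical; the keyword match is a toy stand-in for the judgment a reviewer would actually apply.

```python
from typing import Callable


def review(
    content: str,
    pairs: list[tuple[str, str]],
    priority: set[str],
    shows: Callable[[str, str], bool],
) -> list[str]:
    """Hypothetical helper: list the revisions a draft appears to need."""
    if not 2 <= len(priority) <= 3:
        raise ValueError("prioritize 2-3 attributes")
    actions = []
    for we_are, we_are_not in pairs:
        # Steps 2 and 3: every boundary is checked, whatever the priority.
        if shows(content, we_are_not):
            actions.append(f"revise: {we_are_not}")
        # Steps 1 and 4: only prioritized attributes count as missing.
        if we_are in priority and not shows(content, we_are):
            actions.append(f"add: {we_are}")
    return actions


# Assumption: invented cue phrases, for illustration only.
CUES = {
    "Confident": ["we stand behind"],
    "Arrogant": ["obviously"],
    "Direct": ["in short"],
}


def keyword_judge(content: str, trait: str) -> bool:
    """Toy judge: True if any cue phrase for the trait appears in the content."""
    text = content.lower()
    return any(cue in text for cue in CUES.get(trait, []))


PAIRS = [
    ("Confident", "Arrogant"),
    ("Direct", "Blunt or aggressive"),
    ("Data-driven", "Dry or academic"),
]
DRAFT = "Obviously our product is the only serious option."

print(review(DRAFT, PAIRS, {"Confident", "Direct"}, keyword_judge))
# ['revise: Arrogant', 'add: Confident', 'add: Direct']
```

"Data-driven" is also absent from the draft, but it is not flagged because it was not prioritized.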

## Tone Flexes: The Three Dimensions

Tone adjusts along three independent dimensions:

### 1. Formality
How formal or casual the language is.

| Level | Signals | When |
|-------|---------|------|
| High | Complete sentences, industry terminology, structured format | Proposals, RFPs, enterprise comms |
| Medium | Clear and professional but conversational | Most emails, presentations, blog posts |
| Low | Casual language, contractions, personality shows through | Social media, internal comms, Slack |

### 2. Energy
How much enthusiasm, urgency, or dynamism the content conveys.

| Level | Signals | When |
|-------|---------|------|
| High | Active verbs, short sentences, visible excitement | Product launches, cold outreach hooks, social media |
| Medium | Steady pace, balanced between informative and engaging | Discovery content, follow-ups, case studies |
| Warm | Empathetic, supportive, understanding | Customer success, objection handling, bad news |
| Low | Measured, thoughtful, deliberate | Legal language, policy docs, sensitive topics |

### 3. Technical Depth
How much domain expertise or technical detail is included.

| Level | Signals | When |
|-------|---------|------|
| High | Technical terminology, architecture details, specs | Technical audience, implementation proposals, API docs |
| Medium | Industry terms explained when needed, features described clearly | Mixed audience, product demos, mid-funnel content |
| Low | Outcome-focused, benefits over features, no jargon | Executive audience, cold outreach, social media |
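
One way to see what "independent" means is to model each dimension as its own type. This is a minimal sketch using the levels from the three tables; the class names (`Formality`, `Energy`, `Depth`, `Tone`) are hypothetical.

```python
from dataclasses import dataclass, replace
from enum import Enum
from itertools import product


class Formality(Enum):
    HIGH = "High"
    MEDIUM = "Medium"
    LOW = "Low"


class Energy(Enum):
    HIGH = "High"
    MEDIUM = "Medium"
    WARM = "Warm"  # only Energy has this level
    LOW = "Low"


class Depth(Enum):
    HIGH = "High"
    MEDIUM = "Medium"
    LOW = "Low"


# Hypothetical type: one level per dimension.
@dataclass(frozen=True)
class Tone:
    formality: Formality
    energy: Energy
    depth: Depth


# Independence: any level of one dimension can pair with any level of another.
ALL_TONES = [Tone(f, e, d) for f, e, d in product(Formality, Energy, Depth)]
print(len(ALL_TONES))  # 36 (3 x 4 x 3)

# Changing one dimension leaves the other two untouched.
technical = Tone(Formality.HIGH, Energy.MEDIUM, Depth.HIGH)
executive = replace(technical, depth=Depth.LOW)
print(executive.formality.value, executive.energy.value, executive.depth.value)
# High Medium Low
```

The sketch uses unordered enums because Warm describes a quality (empathy, support) rather than an obvious point between Medium and Low.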

## Tone-by-Context Matrix

Combine the three dimensions for each context. A hyphenated value such as Medium-High falls between the two levels it names.

| Context | Formality | Energy | Technical Depth | Key Principle |
|---------|-----------|--------|-----------------|---------------|
| Cold outreach | Medium | High | Low | Hook fast, earn attention |
| Discovery calls | Medium | Medium-High | Medium | Ask more than tell |
| Demo / presentation | Medium-High | High | High | Show, don't just describe |
| Enterprise proposal | High | Medium | High | ROI and precision |
| Follow-up email | Medium | Medium | Low-Medium | Add new value each touch |
| Social media | Low-Medium | High | Low | Brevity and personality |
| Customer success | Medium | Warm | Medium | Empathy and competence |
| Internal comms | Low | Medium | Varies | Authentic, less polished |
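
The matrix works as a lookup table. This is a minimal sketch, assuming that a "Varies" cell must be resolved by the caller and that an explicit depth overrides the default. `TONE_MATRIX` and `tone_for` are hypothetical names; the values are copied from the matrix.

```python
from typing import Optional

# context -> (formality, energy, technical depth)
TONE_MATRIX = {
    "Cold outreach": ("Medium", "High", "Low"),
    "Discovery calls": ("Medium", "Medium-High", "Medium"),
    "Demo / presentation": ("Medium-High", "High", "High"),
    "Enterprise proposal": ("High", "Medium", "High"),
    "Follow-up email": ("Medium", "Medium", "Low-Medium"),
    "Social media": ("Low-Medium", "High", "Low"),
    "Customer success": ("Medium", "Warm", "Medium"),
    "Internal comms": ("Low", "Medium", "Varies"),
}


def tone_for(context: str, depth: Optional[str] = None) -> dict[str, str]:
    """Hypothetical helper: return tone settings for a known context."""
    formality, energy, default_depth = TONE_MATRIX[context]
    # Assumption: a caller-supplied depth wins over the matrix default.
    resolved = depth or default_depth
    if resolved == "Varies":
        raise ValueError(f"{context}: choose a depth for this audience")
    return {"formality": formality, "energy": energy, "depth": resolved}


print(tone_for("Cold outreach"))
# {'formality': 'Medium', 'energy': 'High', 'depth': 'Low'}
print(tone_for("Internal comms", depth="High"))
# {'formality': 'Low', 'energy': 'Medium', 'depth': 'High'}
```

The override is also useful for demos: the matrix lists them as High depth, while the Technical Depth table places product demos under Medium, so the audience likely decides.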

## Applying Voice + Tone Together

**Example: Cold outreach email**

Voice constants active:
- **Confident**: lead with a strong value claim
- **Direct**: get to the point in the first sentence
- **Approachable**: sound like a person, not a robot

Tone settings:
- Formality: Medium (professional but not stiff)
- Energy: High (earn attention quickly)
- Technical Depth: Low (outcomes, not features)

**Example: Enterprise proposal**

Voice constants active:
- **Data-driven**: back every claim with supporting evidence
- **Confident**: position strongly, without hedging
- **Innovative**: show a forward-thinking approach

Tone settings:
- Formality: High (structured, complete sentences)
- Energy: Medium (steady, not breathless)
- Technical Depth: High (detailed implementation, specs)
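
Both examples follow the same pattern: pick the lead attributes from one fixed voice, then set tone for the context. This is a minimal sketch of that pattern, assuming the five attributes from the illustrative table; `BRAND_VOICE`, `build_brief`, and the one-line brief format are hypothetical.

```python
# Assumption: the illustrative attributes stand in for the user's own table.
BRAND_VOICE = frozenset(
    {"Confident", "Approachable", "Direct", "Data-driven", "Innovative"}
)


def build_brief(
    context: str, leads: list[str], formality: str, energy: str, depth: str
) -> str:
    """Hypothetical helper: combine lead voice attributes with tone settings."""
    unknown = set(leads) - BRAND_VOICE
    if unknown:
        # A context selects from the voice; it cannot add to it.
        raise ValueError(f"not part of the brand voice: {sorted(unknown)}")
    return (
        f"{context} | voice: {', '.join(leads)} | "
        f"formality: {formality}, energy: {energy}, depth: {depth}"
    )


cold = build_brief(
    "Cold outreach email",
    ["Confident", "Direct", "Approachable"],
    "Medium", "High", "Low",
)
proposal = build_brief(
    "Enterprise proposal",
    ["Data-driven", "Confident", "Innovative"],
    "High", "Medium", "High",
)
print(cold)
print(proposal)
```

The two briefs differ on all three tone settings, yet both draw their lead attributes from the same set.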

## Common Enforcement Mistakes

1. **Applying all voice attributes at maximum intensity**: Not every attribute needs to shine in every sentence. Let 2-3 lead for the content type.
2. **Confusing voice with tone**: If the user asks for "casual" content, adjust TONE (lower formality, higher energy). Don't change VOICE (the brand's personality stays the same).
3. **Choosing rigid enforcement over natural flow**: Guidelines are principles, not a checklist. Content should feel natural, not mechanically assembled.
4. **Ignoring the audience**: The same voice can land very differently with a CTO than with a VP of Sales. Flex the tone to fit the reader.
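
The second mistake can be made concrete: a request for "casual" content should move tone settings and leave voice alone. This is a minimal sketch, assuming a five-step scale built from the matrix values, a shift of one step per request, and no shift for Warm energy. `Style`, `shift`, and `make_casual` are hypothetical names.

```python
from dataclasses import dataclass, replace

# Assumption: ordered scale assembled from the values used in the matrix.
SCALE = ["Low", "Low-Medium", "Medium", "Medium-High", "High"]


# Hypothetical type: fixed voice plus two adjustable tone settings.
@dataclass(frozen=True)
class Style:
    voice: tuple[str, ...]
    formality: str
    energy: str


def shift(level: str, steps: int) -> str:
    """Move along the scale, stopping at either end."""
    if level not in SCALE:
        return level  # assumption: off-scale levels such as Warm stay put
    index = SCALE.index(level) + steps
    return SCALE[max(0, min(index, len(SCALE) - 1))]


def make_casual(style: Style) -> Style:
    """Lower formality and raise energy; voice is copied unchanged."""
    return replace(
        style,
        formality=shift(style.formality, -1),
        energy=shift(style.energy, +1),
    )


before = Style(("Confident", "Direct"), formality="Medium", energy="Medium")
after = make_casual(before)
print(after.formality, after.energy)  # Low-Medium Medium-High
print(after.voice == before.voice)  # True
```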
