---
name: discover-brand
description: >
  This skill orchestrates autonomous discovery of brand materials across enterprise
  platforms (Notion, Confluence, Google Drive, Box, SharePoint, Figma, Gong, Granola, Slack).
  It should be used when the user asks to "discover brand materials",
  "find brand documents", "search for brand guidelines", "audit brand content",
  "what brand materials do we have", "find our style guide", "where are our brand docs",
  "do we have a style guide", "discover brand voice", "brand content audit",
  or "find brand assets".
---

# Brand Discovery

Orchestrate autonomous discovery of brand materials across enterprise platforms. This skill directs the discover-brand agent to search connected platforms (Notion, Confluence, Google Drive, Box, Microsoft 365, Figma, Gong, Granola, Slack), triage the sources it finds, and produce a structured discovery report with open questions.

## Discovery Workflow

### 0. Orient the User

Before starting, briefly explain what's about to happen so the user knows what to expect:

"Here's how brand discovery works:

1. **Search** — I'll search your connected platforms (Notion, Google Drive, Slack, etc.) for brand-related materials: style guides, pitch decks, templates, transcripts, and more.
2. **Analyze** — I'll categorize and rank what I find, pull the best sources, and produce a discovery report with what I found, any conflicts, and open questions.
3. **Generate guidelines** — Once you've reviewed the report, I can generate a structured brand voice guideline document from the results.
4. **Save** — Guidelines are saved to `.claude/brand-voice-guidelines.md` in your working folder once you approve them. Nothing is written until that step.

The search usually takes a few minutes depending on how many platforms are connected. Ready to get started?"

Wait for the user to confirm before proceeding. If they have questions about the process, answer them first.

### 1. Check Settings

Read `.claude/brand-voice.local.md` if it exists. Extract:
- Company name
- Which platforms are enabled (notion, confluence, google-drive, box, microsoft-365, figma, gong, granola, slack)
- Search depth preference (standard or deep)
- Max sources limit
- Any known brand material locations listed under "Known Brand Materials"

If no settings file exists, proceed with all connected platforms and standard search depth.

### 2. Validate Platform Coverage

Before confirming scope, check which platforms are actually connected and classify them:

**Document platforms** (where brand guidelines, style guides, templates, and decks live):
- Notion, Confluence, Google Drive, Box, Microsoft 365 (SharePoint/OneDrive)

**Supplementary platforms** (valuable for patterns, but not where brand docs are stored):
- Slack, Gong, Granola, Figma

Apply these rules in order. Rule 1 ends the workflow; rules 2 and 3 only warn, and both can apply at once:

1. **If zero document platforms are connected**: **Stop.** Tell the user: "You don't have any document storage platforms connected (Google Drive, SharePoint, Notion, Confluence, or Box). Brand guidelines and style guides almost always live on one of these. Please connect at least one before running discovery. Gong/Granola/Slack transcripts are valuable supplements but unlikely to contain formal brand documents."

2. **If no Google Drive AND no Microsoft 365 AND no Box**: **Warn** (but proceed): "None of your primary file storage platforms (Google Drive, SharePoint, Box) are connected. Brand documents frequently live on these platforms. Discovery will proceed with [connected platforms], but results may have significant gaps. Consider connecting Google Drive or SharePoint."

3. **If only one platform total is connected**: **Warn** (but proceed): "Only [platform] is connected. Discovery works best with 2+ platforms for cross-source validation. Results from a single platform will have lower confidence scores."
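These three rules can be sketched as set checks over the platform identifiers used in the settings file. The function name and the short message codes are hypothetical; each code stands in for the corresponding user-facing message.

```python
DOCUMENT_PLATFORMS = {"notion", "confluence", "google-drive", "box", "microsoft-365"}
PRIMARY_STORAGE = {"google-drive", "microsoft-365", "box"}


def check_coverage(connected: set[str]) -> tuple[bool, list[str]]:
    """Return (proceed, message_codes). The codes are hypothetical labels."""
    # Rule 1: no document platform at all, so stop immediately.
    if connected.isdisjoint(DOCUMENT_PLATFORMS):
        return False, ["no-document-platform"]

    warnings = []
    # Rule 2: document platforms exist, but none is a primary file store.
    if connected.isdisjoint(PRIMARY_STORAGE):
        warnings.append("no-primary-storage")
    # Rule 3: a single platform allows no cross-source validation.
    if len(connected) == 1:
        warnings.append("single-platform")
    return True, warnings


print(check_coverage({"notion"}))
# (True, ['no-primary-storage', 'single-platform'])
```

A Notion-only setup triggers both warnings, while Slack plus Gong stops at rule 1 even though two platforms are connected.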

### 3. Confirm Scope with User

Before launching discovery, confirm:
- Which platforms to search (default: all connected)
- Whether to include conversation transcripts (Gong, Granola) or just documents
- Any known locations to prioritize

Keep this brief — one question, not a questionnaire.
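A minimal sketch of turning the user's answer into a final platform list, assuming that excluding transcripts means dropping Gong and Granola entirely. The function and parameter names are hypothetical.

```python
from typing import Optional

TRANSCRIPT_PLATFORMS = {"gong", "granola"}


def resolve_scope(
    connected: list[str],
    requested: Optional[list[str]] = None,
    include_transcripts: bool = True,
) -> list[str]:
    """Hypothetical helper: list the platforms to search, in connection order."""
    # Default to everything connected; requested platforms that are
    # not connected are silently left out.
    scope = [p for p in connected if requested is None or p in requested]
    if not include_transcripts:
        # Assumption: "documents only" removes the transcript platforms.
        scope = [p for p in scope if p not in TRANSCRIPT_PLATFORMS]
    return scope


print(resolve_scope(["notion", "gong", "slack"], include_transcripts=False))
# ['notion', 'slack']
```

If the user narrows the scope enough to drop every document platform, it may be worth repeating the step 2 checks on the result.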

### 4. Delegate to Discover-Brand Agent

Launch the discover-brand agent via the Task tool. Provide:
- Company name (from settings or user input)
- Enabled platforms
- Search depth
- Any known URLs or locations to check first
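One way to package these inputs is a short plain-text brief for the agent. This sketch only builds the text and does not model the Task tool call; the function name and the wording of the brief are hypothetical.

```python
from typing import Sequence


def build_brief(
    company: str,
    platforms: Sequence[str],
    depth: str = "standard",
    known_locations: Sequence[str] = (),
) -> str:
    """Hypothetical helper: render the agent's inputs as a text brief."""
    lines = [
        f"Discover brand materials for {company}.",
        f"Platforms: {', '.join(platforms)}",
        f"Search depth: {depth}",
    ]
    # Optional inputs are omitted rather than sent as empty values.
    if known_locations:
        lines.append("Check these locations first:")
        lines.extend(f"- {location}" for location in known_locations)
    return "\n".join(lines)


# "Acme" is a placeholder company name.
print(build_brief("Acme", ["notion", "box"]))
```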

The agent executes the 4-phase discovery algorithm autonomously:
1. **Broad Discovery** — parallel searches across platforms
2. **Source Triage** — categorize and rank sources
3. **Deep Fetch** — retrieve and extract from top sources
4. **Discovery Report** — structured output with open questions
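The data flow through the four phases can be sketched as follows. This is not the agent's implementation: the `searchers`, `triage`, and `fetch` callables, the report keys, and the conflict test (two sources giving different values for the same brand element) are all hypothetical, and the real categories and weights live in `references/source-ranking.md`.

```python
from collections import defaultdict
from concurrent.futures import ThreadPoolExecutor
from typing import Callable


def discover(
    company: str,
    searchers: dict[str, Callable[[str], list[dict]]],
    triage: Callable[[dict], tuple[str, float]],
    fetch: Callable[[dict], dict[str, str]],
    max_sources: int,
) -> dict:
    """Hypothetical four-phase pipeline; all callables are supplied by the caller."""
    with ThreadPoolExecutor() as pool:
        # Phase 1: run one search per platform in parallel, then flatten.
        batches = pool.map(lambda search: search(company), searchers.values())
        found = [source for batch in batches for source in batch]

        # Phase 2: attach a category and score, then rank best first.
        for source in found:
            source["category"], source["score"] = triage(source)
        ranked = sorted(found, key=lambda s: s["score"], reverse=True)

        # Phase 3: extract brand elements from the top sources only.
        top = ranked[:max_sources]
        extracts = list(pool.map(fetch, top))

    # Phase 4: an element with more than one distinct value is a conflict
    # (assumed rule), which becomes an open question.
    elements = defaultdict(set)
    for extract in extracts:
        for element, value in extract.items():
            elements[element].add(value)
    return {
        "found": len(found),
        "analyzed": len(top),
        "elements": dict(elements),
        "open_questions": sorted(e for e, v in elements.items() if len(v) > 1),
    }
```

Ranking before fetching keeps the expensive full-document reads limited to the sources most likely to matter.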

### 5. Present Discovery Report

When the agent returns, present the report to the user with a summary:
- Total sources found and analyzed
- Key brand elements discovered
- Any conflicts between sources
- Open questions requiring team input
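A minimal sketch of that summary. The agent's report is a Markdown document, so this helper takes a dictionary of values read out of it. The key names and the line wording are hypothetical.

```python
def summarize(report: dict) -> str:
    """Hypothetical helper: render the four summary items as bullet lines."""

    def listing(items: list[str]) -> str:
        # Say "none" explicitly so an empty category is not mistaken for an omission.
        return ", ".join(items) if items else "none"

    # This helper's own input keys: found, analyzed, elements, conflicts, open_questions.
    return "\n".join([
        f"- Sources: {report['found']} found, {report['analyzed']} analyzed",
        f"- Brand elements: {listing(report['elements'])}",
        f"- Conflicts: {listing(report['conflicts'])}",
        f"- Open questions: {len(report['open_questions'])}",
    ])
```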

### 6. Offer Next Steps

After presenting the report, offer:
1. **Generate guidelines now**: chain to `/brand-voice:generate-guidelines`, using the discovery report as input
2. **Resolve open questions first**: work through high-priority questions before generating
3. **Save report**: store the discovery report in Notion or as a local file
4. **Expand search**: search additional platforms or increase the search depth if coverage is low

## Open Questions

Open questions arise when the discovery agent encounters ambiguity it cannot resolve:
- Conflicting documents (e.g., 2023 style guide vs. 2024 brand update)
- Missing critical sections (e.g., no social media guidelines found)
- Inconsistent terminology across platforms

Every open question includes an agent recommendation. Present each question as a "confirm or override" decision, not a dead end.
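One possible shape for such a question is sketched here. The class, its fields, and the sample recommendation are hypothetical; the point is that a question cannot be created without a recommendation, so confirming always yields an answer.

```python
from dataclasses import dataclass
from typing import Optional


@dataclass(frozen=True)
class OpenQuestion:
    """Hypothetical record for an ambiguity the agent could not resolve."""
    issue: str
    recommendation: str

    def __post_init__(self) -> None:
        # Reject questions that would be dead ends.
        if not self.recommendation.strip():
            raise ValueError("every open question needs a recommendation")

    def prompt(self) -> str:
        return f"{self.issue}\nRecommendation: {self.recommendation}\nConfirm or override?"

    def resolve(self, override: Optional[str] = None) -> str:
        # No override means the user confirmed the recommendation.
        return self.recommendation if override is None else override


question = OpenQuestion(
    issue="The 2023 style guide conflicts with the 2024 brand update.",
    recommendation="Follow the 2024 brand update.",  # Illustrative choice only.
)
print(question.resolve())
# Follow the 2024 brand update.
```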

## Integration with Other Skills

- **Guideline Generation**: The discover-brand agent returns the discovery report via the Task tool. Pass it directly to the guideline-generation skill as structured input so users do not have to gather sources manually.
- **Brand Voice Enforcement**: Once guidelines are generated from discovery, enforcement uses them automatically.

## Error Handling

- If no platforms are connected, tell the user which platforms the plugin supports and how to connect them.
- If all searches return empty results, flag the discovery as "low coverage" and suggest the user provide documents manually or check platform connections.
- If a platform is connected but returns permission errors, note the gap and continue with other platforms.
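The three cases above can be sketched together. The search functions passed in are this sketch's own, and they raise Python's `PermissionError` when a platform returns a permission error; the function name, result keys, and status labels other than "low coverage" are hypothetical.

```python
from typing import Callable


def search_all(searchers: dict[str, Callable[[], list[str]]]) -> dict:
    """Hypothetical helper: search every platform and record coverage gaps."""
    if not searchers:
        # Caller should list the supported platforms and how to connect them.
        return {"status": "no platforms", "results": [], "gaps": []}

    results, gaps = [], []
    for platform, search in searchers.items():
        try:
            results.extend(search())
        except PermissionError:
            # Note the gap and keep going.
            gaps.append(platform)

    # Nothing found anywhere: flag it so the caller can suggest manual documents.
    status = "ok" if results else "low coverage"
    return {"status": status, "results": results, "gaps": gaps}
```

Catching the error per platform keeps one restricted connection from aborting the whole run, and the `gaps` list gives the report something concrete to disclose.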

## Reference Files

For detailed discovery patterns and algorithms, consult:

- **`references/search-strategies.md`**: Platform-specific search queries and patterns, plus tips for maximizing discovery coverage
- **`references/source-ranking.md`**: Source category definitions, ranking algorithm weights, and triage decision criteria
