# Search Strategies by Platform

Platform-specific query patterns and tips for maximizing brand material discovery.

## Notion (Primary Discovery Engine)

Notion AI Search federates across connected sources (Google Drive, SharePoint, OneDrive, Slack, Jira, Teams), making it the most valuable single search endpoint.

### Query Patterns

**Direct brand searches:**
- "brand guidelines"
- "style guide"
- "brand voice"
- "tone of voice"
- "messaging framework"

**Sales and marketing content:**
- "pitch deck"
- "sales playbook"
- "email templates"
- "value proposition"
- "competitive positioning"

**Operational brand content:**
- "brand update"
- "rebrand"
- "launch messaging"
- "press release template"
- "social media guidelines"

### Tips
- Notion AI Search returns results from connected sources, so one search covers multiple platforms
- Search for the company name + "brand" to find company-specific guidelines
- Check for databases titled "Brand Assets", "Marketing Resources", or "Content Library"
- Look for pages tagged with "brand", "marketing", "style"
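
A minimal sketch of how these patterns could be turned into an ordered query list, with the company-specific query first. The names `QUERY_GROUPS`, `build_notion_queries`, and `is_brand_database`, and the company "Acme", are hypothetical; the sketch only builds strings and does not call Notion.

```python
# Query patterns from this section, most direct group first.
QUERY_GROUPS = {
    "direct": ["brand guidelines", "style guide", "brand voice",
               "tone of voice", "messaging framework"],
    "sales": ["pitch deck", "sales playbook", "email templates",
              "value proposition", "competitive positioning"],
    "operational": ["brand update", "rebrand", "launch messaging",
                    "press release template", "social media guidelines"],
}
BRAND_DATABASES = {"brand assets", "marketing resources", "content library"}


def build_notion_queries(company: str) -> list[str]:
    """Hypothetical helper: company + "brand" first, then the generic patterns."""
    queries = [f"{company.strip()} brand"]
    for group in QUERY_GROUPS.values():
        queries.extend(group)
    return queries


def is_brand_database(title: str) -> bool:
    """Hypothetical helper: case-insensitive match on the database titles to check."""
    return title.strip().casefold() in BRAND_DATABASES


print(build_notion_queries("Acme")[:2])  # ['Acme brand', 'brand guidelines']
```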

## Atlassian Confluence

Enterprises often store official brand documentation in Confluence spaces.

### Query Patterns

**Space-level search:**
- Search for spaces named "Marketing", "Brand", "Communications", or "Sales Enablement"
- Check for spaces labeled "brand", "style-guide", or "guidelines"

**Page-level search:**
- "brand style guide"
- "voice and tone guidelines"
- "messaging framework"
- "content standards"
- "editorial guidelines"

**Template search:**
- "email template"
- "proposal template"
- "presentation template"

### Tips
- Confluence spaces often have hierarchical page trees, so find the brand root page and explore its child pages
- Check for recently updated pages (brand guidelines evolve)
- Look for pages with many watchers, which usually indicates important shared content
- Search attachments for PDF brand guides uploaded to Confluence pages
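
If the connector accepts Confluence Query Language (CQL), which is an assumption here, the page, page-tree, and attachment searches can be expressed as query strings. In this sketch the helpers `cql_string` and `build_cql`, the space key `MKTG`, and the page ID are hypothetical.

```python
from typing import Optional


def cql_string(value: str) -> str:
    """Quote a value for CQL, escaping backslashes and double quotes."""
    escaped = value.replace("\\", "\\\\").replace('"', '\\"')
    return f'"{escaped}"'


def build_cql(text: str, content_type: str = "page",
              space_key: Optional[str] = None,
              root_page_id: Optional[int] = None) -> str:
    """Hypothetical helper: text search with the most recently updated content first."""
    clauses = [f"type = {content_type}", f"text ~ {cql_string(text)}"]
    if space_key:
        clauses.append(f"space = {cql_string(space_key)}")
    if root_page_id is not None:
        # Restrict results to descendants of the brand root page.
        clauses.append(f"ancestor = {root_page_id}")
    return " AND ".join(clauses) + " ORDER BY lastmodified DESC"


# "MKTG" and 12345 are placeholder values.
print(build_cql("brand style guide", space_key="MKTG"))
print(build_cql("voice and tone guidelines", root_page_id=12345))
print(build_cql("brand guide", content_type="attachment"))
```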

## Box

Box is cloud file storage where official brand documents, shared decks, and style guides frequently live.

### Query Patterns

**Folder search:**
- "Brand Guidelines"
- "Marketing Assets"
- "Brand Kit"
- "Style Guide"
- "Sales Collateral"

**Document search:**
- "brand guide" (PDF, DOCX, Word)
- "style guide" (PDF, DOCX, Word)
- "messaging document"
- "brand standards"

### Tips
- Box often contains the "source of truth" brand guides as PDFs or Word docs
- Check shared folders with company-wide access
- Look for folders shared with the marketing or brand team
- Search for recently modified brand documents to find the latest version
- Use Box metadata search to filter by content type or custom attributes
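
A minimal sketch of the folder and document searches, assuming direct access to the Box REST search endpoint (a connector may expose these options under other names). The helper `box_search_url` is hypothetical; it only builds the URL, and authentication is left out.

```python
from typing import Sequence
from urllib.parse import urlencode

# Assumption: the Box REST API is called directly.
BOX_SEARCH_URL = "https://api.box.com/2.0/search"


def box_search_url(phrase: str, item_type: str = "file",
                   extensions: Sequence[str] = ()) -> str:
    """Hypothetical helper: exact-phrase search, most recently modified first."""
    params = {
        "query": f'"{phrase}"',  # double quotes request an exact match
        "type": item_type,       # "file" or "folder"
        "sort": "modified_at",
        "direction": "DESC",
    }
    if extensions:
        params["file_extensions"] = ",".join(extensions)
    return f"{BOX_SEARCH_URL}?{urlencode(params)}"


print(box_search_url("Brand Guidelines", item_type="folder"))
print(box_search_url("brand guide", extensions=["pdf", "docx"]))
```

Sorting by modification date puts the likely latest version of a guide at the top of the results.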

## Google Drive

Google Drive stores shared brand documents, marketing materials, and official style guides.

### Query Patterns

**Folder search:**
- "Brand Guidelines"
- "Marketing"
- "Brand Assets"
- "Style Guide"

**Document search:**
- "brand guide" (PDFs, Google Docs, Google Slides)
- "style guide"
- "messaging framework"
- "brand standards"
- "brand voice"

### Tips
- Check team-wide shared drives, where brand materials often live
- Look for recently modified brand documents to find the latest version
- Search by owner (marketing team members) to surface brand-owned content
- Google Docs and Slides are common formats for living brand documents
- Check Google Slides for brand overview decks
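
A minimal sketch of the document search, assuming the Drive API v3 `files.list` method is available. It combines a phrase, file formats, and an optional owner, and includes shared drives. The helpers `drive_literal` and `drive_list_params` and the email address are hypothetical.

```python
from typing import Optional, Sequence

MIME_TYPES = {
    "pdf": "application/pdf",
    "doc": "application/vnd.google-apps.document",
    "slides": "application/vnd.google-apps.presentation",
}


def drive_literal(value: str) -> str:
    """Quote a value for a Drive query, escaping backslashes and single quotes."""
    return "'" + value.replace("\\", "\\\\").replace("'", "\\'") + "'"


def drive_list_params(phrase: str, kinds: Sequence[str] = (),
                      owner: Optional[str] = None) -> dict:
    """Hypothetical helper: parameters for a files.list call."""
    exact = drive_literal(f'"{phrase}"')  # inner double quotes match the phrase
    clauses = [f"fullText contains {exact}", "trashed = false"]
    if kinds:
        mime = " or ".join(
            f"mimeType = {drive_literal(MIME_TYPES[kind])}" for kind in kinds
        )
        clauses.append(f"({mime})")
    if owner:
        clauses.append(f"{drive_literal(owner)} in owners")
    return {
        "q": " and ".join(clauses),
        "corpora": "allDrives",  # include shared drives
        "includeItemsFromAllDrives": True,
        "supportsAllDrives": True,
        "fields": "nextPageToken, files(id, name, mimeType, modifiedTime)",
    }


print(drive_list_params("brand guide", ["pdf", "doc", "slides"])["q"])
# Placeholder address for a marketing team member.
print(drive_list_params("brand voice", owner="lead@example.com")["q"])
```

Files in a shared drive belong to the drive rather than to an individual, so it is safer to run the owner filter as a separate query. Requesting `modifiedTime` lets the caller sort results by recency afterward.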

## Microsoft 365 (SharePoint / OneDrive)

Enterprise organizations often centralize brand documentation on SharePoint sites.

### Query Patterns

**SharePoint site search:**
- Search marketing or communications SharePoint sites
- "brand guidelines"
- "style guide"
- "brand standards"
- "messaging framework"

**Document library search:**
- Check document libraries in marketing/communications sites
- "brand guide" (Word, PDF, PowerPoint)
- "brand book"
- "editorial guidelines"

**OneDrive search:**
- "brand" files in shared OneDrive folders
- "style guide" shared with the organization

### Tips
- Check marketing/communications SharePoint sites first; they are the most common location for brand docs
- Search document libraries for PDF brand guides and PowerPoint brand decks
- Look for brand-tagged content using SharePoint metadata
- OneDrive shared folders may contain working drafts of brand materials
- Use SharePoint search and document library tools when available
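
A minimal sketch of the site-scoped document search, assuming the Microsoft Graph search endpoint (`POST /search/query`) with a Keyword Query Language (KQL) query string. The helper `graph_search_body` and the site URL are hypothetical; the sketch builds the request body without sending it.

```python
import json
from typing import Optional, Sequence


def graph_search_body(phrase: str, filetypes: Sequence[str] = (),
                      site_url: Optional[str] = None, size: int = 25) -> dict:
    """Hypothetical helper: request body for a SharePoint/OneDrive file search."""
    terms = [f'"{phrase}"']
    if filetypes:
        terms.append("(" + " OR ".join(f"filetype:{t}" for t in filetypes) + ")")
    if site_url:
        # Limit results to one site, such as marketing or communications.
        terms.append(f'path:"{site_url}"')
    return {
        "requests": [{
            "entityTypes": ["driveItem"],  # files and folders
            "query": {"queryString": " AND ".join(terms)},
            "from": 0,
            "size": size,
        }]
    }


# Placeholder site URL.
body = graph_search_body("brand guide", ["docx", "pdf", "pptx"],
                         "https://example.sharepoint.com/sites/marketing")
print(json.dumps(body, indent=2))
```

Running the site-scoped query first and then repeating it without `site_url` follows the tip of checking marketing sites before the rest of the tenant.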

## Slack

Slack channels contain informal brand discussions, decisions, and evolving brand voice patterns.

### Query Patterns

**Channel search:**
- Look for channels such as #brand, #marketing, #brand-voice, #style-guide, and #creative
- Check channel topics and descriptions for brand-related content

**Message search:**
- "brand guidelines"
- "brand voice"
- "tone of voice"
- "style guide"
- "brand update"

**Pinned messages:**
- Check pinned messages in #brand and #marketing channels
- Pinned items often contain approved brand resources or decisions

### Tips
- Search #brand and #marketing first; they are the channels most likely to contain brand discussions
- Look for pinned messages, since teams often pin brand guidelines and decisions
- Find brand discussion threads for context on how the brand has evolved
- Slack is a conversational source, so it ranks in the CONVERSATIONAL tier during source triage
- Recent messages may reveal brand changes not yet documented formally
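
A minimal sketch of the pinned-message and message searches, written with Slack's search modifiers (`in:`, `has:pin`, `after:`). The helper `slack_queries` and the cutoff date are hypothetical.

```python
from datetime import date
from typing import Sequence


def slack_queries(phrases: Sequence[str], channels: Sequence[str],
                  since: date) -> list[str]:
    """Hypothetical helper: pinned items first, then recent phrase matches."""
    # Pins often hold approved resources, so they get no date filter.
    queries = [f"in:#{channel} has:pin" for channel in channels]
    for channel in channels:
        for phrase in phrases:
            queries.append(f'"{phrase}" in:#{channel} after:{since.isoformat()}')
    return queries


# The cutoff date is a placeholder.
for query in slack_queries(["brand voice"], ["brand", "marketing"], date(2024, 1, 1)):
    print(query)
```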

## Gong (Conversation Intelligence)

Sales call transcripts reveal how the brand actually communicates in practice.

### Query Patterns

**Call search:**
- Search for calls tagged "won" or "closed-won" (examples of the brand voice applied successfully)
- Filter by top performers (their language patterns define the implicit brand voice)
- Look for calls tagged "demo", "discovery", or "closing"

**Transcript search:**
- Search transcripts for company-specific value propositions
- Look for recurring phrases across successful calls
- Find calls where competitors are discussed (reveals positioning)

### Tips
- Focus on successful calls, which show the brand voice that works
- Compare the language of top performers with that of average performers
- Look for consistent opening lines and closing patterns
- Note objection-handling language, which reveals brand positioning under pressure
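
One simple way to compare the two groups is to measure the share of calls in which each word n-gram appears and keep the phrases that top performers use much more often. This is a sketch under that assumption, not a Gong feature; the helpers, the `min_gap` threshold, and the sample transcripts are hypothetical.

```python
import re
from collections import Counter


def phrase_rates(transcripts: list[str], n: int) -> dict[str, float]:
    """Fraction of transcripts that contain each n-word phrase."""
    counts: Counter = Counter()
    for text in transcripts:
        words = re.findall(r"[a-z']+", text.lower())
        # A set counts each phrase once per call, however often it repeats.
        counts.update({" ".join(words[i:i + n]) for i in range(len(words) - n + 1)})
    return {phrase: count / len(transcripts) for phrase, count in counts.items()}


def distinctive_phrases(top: list[str], average: list[str],
                        n: int = 3, min_gap: float = 0.75) -> list[str]:
    """Hypothetical helper: phrases far more common in top-performer calls."""
    top_rates, average_rates = phrase_rates(top, n), phrase_rates(average, n)
    gaps = {p: rate - average_rates.get(p, 0.0) for p, rate in top_rates.items()}
    kept = [p for p, gap in gaps.items() if gap >= min_gap]
    return sorted(kept, key=lambda p: (-gaps[p], p))


# Invented sample lines, for illustration only.
top_calls = ["We help teams ship with confidence",
             "Our goal is that you ship with confidence"]
average_calls = ["We help teams save money",
                 "Let me walk you through pricing"]
print(distinctive_phrases(top_calls, average_calls))  # ['ship with confidence']
```

Counting per call rather than per mention keeps one talkative rep from dominating the result. Real transcripts would likely need a lower threshold and should be limited to the rep's side of the conversation.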

## Granola (Meeting Intelligence)

Granola is an AI notepad for meetings that provides meeting notes and transcripts.

### Query Patterns

**Meeting search:**
- Query for meetings related to "brand", "positioning", or "messaging"
- List recent meetings and filter for customer-facing calls
- Search for strategy sessions and brand planning meetings

**Transcript retrieval:**
- Get full transcripts from high-signal meetings
- Look for recurring themes in meeting notes
- Find meetings with key stakeholders (marketing leads, executives)

### Tips
- Granola captures meeting notes and transcripts; both are valuable
- Meeting notes often contain summarized brand decisions and action items
- Look for recurring meeting series (weekly brand syncs, marketing standups)
- Cross-reference Granola meeting notes with Gong call transcripts when both are available
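
A minimal sketch of spotting recurring series and pairing Granola meetings with Gong calls. The `Meeting` record, both helpers, the matching rule (same day plus shared attendees), and the sample data are assumptions; neither product's data model is implied.

```python
from collections import Counter
from dataclasses import dataclass
from datetime import date


@dataclass(frozen=True)
class Meeting:
    """Hypothetical record that both sources are mapped into."""
    title: str
    day: date
    attendees: frozenset


def recurring_series(meetings: list[Meeting], min_count: int = 3) -> list[str]:
    """Titles (case-folded) that appear at least min_count times."""
    counts = Counter(m.title.strip().casefold() for m in meetings)
    return sorted(title for title, count in counts.items() if count >= min_count)


def cross_reference(granola: list[Meeting], gong: list[Meeting],
                    min_shared: int = 2) -> list[tuple[str, str]]:
    """Assumed rule: same day and at least min_shared attendees in common."""
    return [
        (note.title, call.title)
        for note in granola
        for call in gong
        if note.day == call.day
        and len(note.attendees & call.attendees) >= min_shared
    ]


# Invented sample data.
team = frozenset({"ana", "raj"})
notes = [Meeting("Brand Sync", date(2024, 5, d), team) for d in (6, 13, 20)]
calls = [Meeting("Demo call", date(2024, 5, 13), frozenset({"ana", "raj", "lee"}))]
print(recurring_series(notes))        # ['brand sync']
print(cross_reference(notes, calls))  # [('Brand Sync', 'Demo call')]
```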

## Figma (Brand Design Systems)

Visual brand elements inform voice and tone indirectly.

### Query Patterns

**File search:**
- "brand design system"
- "design tokens"
- "brand kit"
- "style guide"
- "component library"

**Component search:**
- Look for files with brand colors and typography scales
- Find component documentation with usage guidelines
- Check for content/copy guidelines in design system docs

### Tips
- Figma design systems often include writing guidelines alongside visual specs
- Check file descriptions and comments for brand context
- Look for "voice and tone" sections within design system documentation
- Brand personality descriptions in design files reveal voice attributes
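
A minimal sketch of locating writing guidance inside a file, assuming its node tree is already fetched in the shape the Figma REST API returns (nodes with `type`, `name`, and `children`, and `characters` on text nodes). The keyword list, the helper `find_voice_sections`, and the sample tree are hypothetical.

```python
from typing import Iterator

# Assumed keywords, based on the tips in this section.
KEYWORDS = ("voice and tone", "brand personality", "writing guidelines")


def find_voice_sections(node: dict, path: tuple = ()) -> Iterator[str]:
    """Yield the layer path of each node whose name or text matches a keyword."""
    name = node.get("name", "")
    path = path + (name,)
    text = node.get("characters", "") if node.get("type") == "TEXT" else ""
    if any(keyword in f"{name} {text}".lower() for keyword in KEYWORDS):
        yield " / ".join(path)
    for child in node.get("children", []):
        yield from find_voice_sections(child, path)


# Invented sample tree.
document = {
    "type": "DOCUMENT", "name": "Document", "children": [
        {"type": "CANVAS", "name": "Foundations", "children": [
            {"type": "FRAME", "name": "Colors"},
            {"type": "TEXT", "name": "Heading", "characters": "Voice and Tone"},
        ]},
    ],
}
print(list(find_voice_sections(document)))  # ['Document / Foundations / Heading']
```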

## Cross-Platform Search Tips

### Maximizing Coverage
1. Start with Notion AI Search (broadest coverage via federation)
2. Follow up with Confluence for enterprise documentation
3. Check Google Drive for official brand documents
4. Check Box for cloud-stored brand documents
5. Search SharePoint/OneDrive for enterprise files
6. Search Slack for brand discussions and decisions
7. Search Gong for conversational brand patterns
8. Search Granola for meeting transcripts and notes
9. Review Figma for design-embedded brand guidelines
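
The sequence above can be sketched as a loop over whichever platforms are connected. The `connectors` mapping (platform name to search function), the platform keys, and `run_discovery` are hypothetical stand-ins for the real tools.

```python
from typing import Callable

# Same order as the numbered steps; the key names are assumptions.
SEARCH_ORDER = ["notion", "confluence", "google_drive", "box", "microsoft_365",
                "slack", "gong", "granola", "figma"]


def run_discovery(connectors: dict[str, Callable[[str], list]],
                  query: str) -> tuple[dict[str, list], list[str]]:
    """Search connected platforms in priority order and list the ones skipped."""
    results, skipped = {}, []
    for platform in SEARCH_ORDER:
        search = connectors.get(platform)
        if search is None:
            skipped.append(platform)
            continue
        results[platform] = search(query)
    return results, skipped


# Stub connectors stand in for real search tools.
stubs = {"slack": lambda q: [f"thread: {q}"], "notion": lambda q: [f"page: {q}"]}
found, missing = run_discovery(stubs, "brand voice")
print(list(found))  # ['notion', 'slack']
```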

### Avoiding Duplicates
- Track source URLs to detect the same document across platforms
- When the same content appears on multiple platforms, prefer the most recently updated version
- Note when Notion federation returns results from other platforms to avoid double-searching
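
A minimal sketch of URL-based deduplication that keeps the most recently updated hit. The normalization rules, the result fields (`url`, `updated`, `via`), both helpers, and the sample URLs are assumptions.

```python
from datetime import date
from urllib.parse import parse_qsl, urlencode, urlsplit, urlunsplit


def normalize_url(url: str) -> str:
    """Assumed rules: lowercase host, drop fragment, trailing slash, utm_* params."""
    parts = urlsplit(url)
    # Other query parameters are kept because they may identify the document.
    query = [(key, value)
             for key, value in parse_qsl(parts.query, keep_blank_values=True)
             if not key.startswith("utm_")]
    return urlunsplit((parts.scheme.lower(), parts.netloc.lower(),
                       parts.path.rstrip("/"), urlencode(sorted(query)), ""))


def deduplicate(results: list[dict]) -> list[dict]:
    """Keep one result per normalized URL, preferring the latest update."""
    latest: dict[str, dict] = {}
    for item in results:
        key = normalize_url(item["url"])
        if key not in latest or item["updated"] > latest[key]["updated"]:
            latest[key] = item
    return list(latest.values())


# Invented sample: one document found via Notion federation and directly.
hits = [
    {"url": "https://Example.com/guide/?utm_source=x", "updated": date(2024, 1, 5), "via": "notion"},
    {"url": "https://example.com/guide#intro", "updated": date(2024, 3, 1), "via": "drive"},
]
print([item["via"] for item in deduplicate(hits)])  # ['drive']
```

URL matching catches the same file surfaced twice. A copy uploaded to a second platform has a different URL, so detecting it requires comparing titles or content.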

### Recency Focus
- Focus on content from the last 12 months for operational, conversational, and contextual sources
- Search further back only when looking for explicit brand documents (style guides, brand books)
- When results include older content, prefer the most recently updated version
- Flag any non-AUTHORITATIVE source older than 12 months, since it may reflect outdated positioning
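
The flagging rule can be sketched as a single check. Treating 12 months as 365 days is an assumption, and the helper `needs_recency_flag` and the dates are hypothetical.

```python
from datetime import date, timedelta

RECENCY_WINDOW = timedelta(days=365)  # assumption: 12 months is 365 days


def needs_recency_flag(tier: str, updated: date, today: date) -> bool:
    """Hypothetical helper: flag non-AUTHORITATIVE sources older than the window."""
    if tier == "AUTHORITATIVE":
        return False  # explicit brand documents are exempt from the flag
    return today - updated > RECENCY_WINDOW


today = date(2025, 6, 1)  # placeholder date
print(needs_recency_flag("CONVERSATIONAL", date(2023, 1, 10), today))  # True
print(needs_recency_flag("AUTHORITATIVE", date(2023, 1, 10), today))   # False
```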

### Handling No Results
- If a platform returns zero results, try broader queries ("marketing", "sales")
- Check whether the platform is actually connected and authenticated
- Note the gap in the discovery report; the absence of content on a platform is itself useful information
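
These steps can be sketched as a fallback chain. The `search` and `is_connected` callables, the helper `search_with_fallback`, and the wording of the gap notes are hypothetical.

```python
from typing import Callable, Optional

BROAD_QUERIES = ["marketing", "sales"]


def search_with_fallback(platform: str, queries: list[str],
                         search: Callable[[str], list],
                         is_connected: Callable[[], bool]
                         ) -> tuple[list, Optional[str]]:
    """Hypothetical helper: return (hits, gap note for the discovery report)."""
    # Try the specific queries first, then the broader ones.
    for batch in (queries, BROAD_QUERIES):
        hits = [hit for query in batch for hit in search(query)]
        if hits:
            return hits, None
    # Separate a connection problem from a platform with no matching content.
    if not is_connected():
        return [], f"{platform}: not connected or not authenticated"
    return [], f"{platform}: connected, but no brand content found"


# Stub index standing in for a real connector.
index = {"marketing": ["Q3 plan"]}
print(search_with_fallback("box", ["brand guide"],
                           lambda q: index.get(q, []), lambda: True))
# (['Q3 plan'], None)
```

Keeping the two gap notes distinct matters because an empty result only says something about the brand's content when the connection works.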
