# Source Ranking Algorithm

How to categorize, rank, and prioritize discovered brand sources.

## Source Categories

### AUTHORITATIVE
Official, approved brand documentation. Highest trust level.

**Signals:**
- Published style guides or brand books
- Authored or approved by the C-suite or marketing leadership
- Lives in an official "Brand" folder or Confluence space
- Has version numbers or approval dates
- Referenced by other documents as "the brand guide"

**Examples:**
- "Acme Corp Brand Guidelines v3.2.pdf"
- "Official Style Guide" page in Confluence Marketing space
- Brand book in Google Drive with company-wide sharing
- Brand book in Box with company-wide sharing
- Official Style Guide in SharePoint Marketing site

**Trust weight:** 1.0 (baseline)

### OPERATIONAL
Brand applied in practice. Shows how guidelines manifest in real content.

**Signals:**
- Templates actively used by teams
- Sales playbooks with messaging guidance
- Email sequences with established tone
- Presentation templates with brand messaging

**Examples:**
- "Cold Email Templates Q4 2024"
- "Enterprise Sales Playbook"
- "Customer Success Response Templates"
- Pitch deck templates in Google Slides
- Email templates in Outlook
- Sales playbook on SharePoint

**Trust weight:** 0.8

### CONVERSATIONAL
Implicit brand voice from actual communications.

**Signals:**
- Sales call transcripts (especially successful ones)
- Meeting notes with customer-facing language
- Internal discussions about positioning
- Slack threads discussing brand decisions

**Examples:**
- Gong recordings of top performer calls
- Meeting notes from brand strategy sessions
- Customer success call transcripts
- Slack #brand channel discussions about tone

**Trust weight:** 0.6 (valuable for patterns, not prescriptive)

### CONTEXTUAL
Background information that informs the brand but doesn't define it directly.

**Signals:**
- Design files without explicit brand guidelines
- Competitor analysis documents
- Industry reports
- Product documentation

**Examples:**
- Figma component library (visual only)
- "Competitive Landscape Q3 2024"
- Product feature specifications

**Trust weight:** 0.3

### STALE
Outdated content superseded by newer versions.

**Signals:**
- Older version when a newer version exists
- Pre-rebrand materials after a rebrand
- Documents explicitly marked as deprecated
- Content more than 2 years old without updates

**Examples:**
- "Brand Guidelines v1.0" when v3.2 exists
- "2022 Style Guide" when "2024 Brand Update" exists
- Documents in an "Archive" or "Deprecated" folder

**Trust weight:** 0.1 (flag for review, do not rely on)
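A source can match signals from more than one category, so the checks need an order. This is a minimal sketch, assuming the signals have already been reduced to flags. The `Signals` fields, `categorize`, and the precedence order are hypothetical; only the category names and trust weights come from the definitions above.

```python
from dataclasses import dataclass

# Default trust weights from the category definitions.
TRUST_WEIGHT = {
    "AUTHORITATIVE": 1.0,
    "OPERATIONAL": 0.8,
    "CONVERSATIONAL": 0.6,
    "CONTEXTUAL": 0.3,
    "STALE": 0.1,
}


@dataclass
class Signals:
    """Hypothetical flags extracted for one source during triage."""
    superseded: bool = False    # newer version exists, or pre-rebrand
    deprecated: bool = False    # marked deprecated or in an Archive folder
    official: bool = False      # approved style guide or brand book
    template: bool = False      # template, playbook, or sequence in use
    conversation: bool = False  # transcript, meeting notes, chat thread
    age_months: float = 0.0     # months since the last update


def categorize(s: Signals) -> str:
    # Assumed precedence: supersession beats every other signal.
    if s.superseded or s.deprecated:
        return "STALE"
    # Official guides are checked before age, so age alone never demotes them.
    if s.official:
        return "AUTHORITATIVE"
    if s.age_months > 24:
        return "STALE"
    if s.template:
        return "OPERATIONAL"
    if s.conversation:
        return "CONVERSATIONAL"
    return "CONTEXTUAL"  # assumed fallback for background material
```

Checking supersession first means "Brand Guidelines v1.0" lands in STALE once v3.2 exists, even though it is an official document.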

## Ranking Algorithm

Score each source on these five factors, listed in descending order of weight:

### 1. Recency (Weight: 30%)

More recent sources are more likely to reflect the current brand voice.

- **Score 1.0**: Updated within the last 6 months
- **Score 0.7**: Updated within the last year
- **Score 0.4**: Updated within the last 2 years
- **Score 0.1**: Older than 2 years
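The bands overlap as written (a 3-month-old source is also within the last year), so the first matching band should win. A minimal sketch follows; the function name, the day counts (183, 365, 730), and the inclusive boundaries are assumptions.

```python
from datetime import date


def recency_score(updated: date, today: date) -> float:
    """Hypothetical helper: map the last-updated date to a recency band."""
    age_days = (today - updated).days
    # Assumed day counts; bands are checked from newest to oldest.
    if age_days <= 183:  # about 6 months
        return 1.0
    if age_days <= 365:  # about 1 year
        return 0.7
    if age_days <= 730:  # about 2 years
        return 0.4
    return 0.1


print(recency_score(date(2024, 3, 1), date(2025, 1, 1)))  # → 0.7
```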

When two sources conflict, the more recent one wins unless the older source is explicitly marked as the "official" guide.

Always prefer the most recent version of any document. When multiple sources cover the same topic, give the newest one the most weight. In the discovery report, flag any non-AUTHORITATIVE source older than 12 months.
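The conflict rule can be sketched as a pairwise comparison. `Source` and `resolve_conflict` are hypothetical names.

```python
from dataclasses import dataclass
from datetime import date


@dataclass
class Source:
    """Hypothetical record with only the fields this rule needs."""
    name: str
    updated: date
    marked_official: bool = False


def resolve_conflict(a: Source, b: Source) -> Source:
    older, newer = sorted((a, b), key=lambda s: s.updated)
    # The older source wins only if it carries the "official" mark.
    if older.marked_official:
        return older
    # Otherwise, recency decides.
    return newer
```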

### Recency Cutoffs

In addition to the recency score, apply hard cutoffs to keep stale content out of the deep fetch:

**AUTHORITATIVE sources**: No hard cutoff. Official brand guides remain valid regardless of age unless explicitly superseded by a newer version.

**OPERATIONAL, CONVERSATIONAL, CONTEXTUAL sources**: Exclude from deep fetch if older than 12 months, with one exception: if zero sources in a category fall within the 12-month window, include the single most recent source from that category and flag it as potentially stale.

**STALE sources**: Exclude entirely from deep fetch. Include in the discovery report for reference only.

These cutoffs apply at the deep-fetch stage (Phase 3). All sources are still collected during broad discovery (Phase 1) and triaged in Phase 2; the cutoffs only filter what gets fully retrieved and analyzed.
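Because the fallback depends on what else is in the category, the cutoffs have to be evaluated per category rather than per source. One possible sketch, with hypothetical `Source` and `apply_cutoffs` names and the assumption that exactly 12 months still counts as inside the window:

```python
from collections import defaultdict
from dataclasses import dataclass, replace


@dataclass(frozen=True)
class Source:
    """Hypothetical record with only the fields the cutoffs need."""
    name: str
    category: str
    age_months: float
    potentially_stale: bool = False


def apply_cutoffs(sources: list[Source]) -> list[Source]:
    """Return the sources that remain eligible for deep fetch."""
    by_category = defaultdict(list)
    for s in sources:
        by_category[s.category].append(s)

    eligible = []
    for category, group in by_category.items():
        if category == "STALE":
            continue  # report only, never fetched
        if category == "AUTHORITATIVE":
            eligible.extend(group)  # no age cutoff
            continue
        fresh = [s for s in group if s.age_months <= 12]  # assumed inclusive
        if fresh:
            eligible.extend(fresh)
        else:
            # Nothing in the window: keep the newest source and flag it.
            newest = min(group, key=lambda s: s.age_months)
            eligible.append(replace(newest, potentially_stale=True))
    return eligible
```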

### 2. Explicitness (Weight: 25%)

Sources that explicitly define brand voice outrank those that merely demonstrate it.

- **Score 1.0**: Explicit brand instructions ("Our voice is...")
- **Score 0.7**: Documented tone guidelines ("Emails should be...")
- **Score 0.4**: Implicit patterns in templates or examples
- **Score 0.2**: Inferred from conversational patterns

### 3. Authority (Weight: 20%)

Higher organizational authority indicates more trustworthy brand definitions.

- **Score 1.0**: Official brand team or C-suite authored
- **Score 0.7**: Marketing leadership authored
- **Score 0.4**: Team leads or senior ICs
- **Score 0.2**: Individual contributor or unknown author

### 4. Specificity (Weight: 15%)

Detailed, actionable guidance outranks vague principles.

- **Score 1.0**: Specific rules with examples ("Use 'platform' not 'tool'")
- **Score 0.7**: Detailed guidelines ("Tone should be warm but professional")
- **Score 0.4**: General principles ("Be authentic")
- **Score 0.2**: Abstract values only ("We believe in innovation")
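Explicitness, authority, and specificity are judgment calls that each map to one of four fixed scores, so they fit naturally into lookup tables. In this sketch the level labels and `rubric_scores` are hypothetical; the numbers are the ones listed for each factor.

```python
from typing import Optional

# Level labels are hypothetical shorthand for the rubric rows.
EXPLICITNESS = {"explicit_instruction": 1.0, "tone_guideline": 0.7,
                "template_pattern": 0.4, "conversational": 0.2}
AUTHORITY = {"brand_team_or_c_suite": 1.0, "marketing_leadership": 0.7,
             "lead_or_senior_ic": 0.4, "ic_or_unknown": 0.2}
SPECIFICITY = {"rule_with_example": 1.0, "detailed_guideline": 0.7,
               "general_principle": 0.4, "abstract_value": 0.2}


def rubric_scores(explicitness: str, specificity: str,
                  author: Optional[str] = None) -> dict[str, float]:
    return {
        "explicitness": EXPLICITNESS[explicitness],
        # A missing author falls into the lowest authority band.
        "authority": AUTHORITY[author or "ic_or_unknown"],
        "specificity": SPECIFICITY[specificity],
    }
```

An unrecognized label raises `KeyError` instead of silently receiving a default score.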

### 5. Cross-Source Consistency (Weight: 10%)

Elements corroborated across multiple sources rank higher.

- **Score 1.0**: Appears in 3+ independent sources
- **Score 0.7**: Appears in 2 independent sources
- **Score 0.4**: Appears in 1 source only
- **Score 0.1**: Contradicted by another source
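A minimal sketch of this factor's scores by number of independent sources. The function name is hypothetical.

```python
def consistency_score(independent: int) -> float:
    """Hypothetical helper: score one brand element by its corroboration."""
    if independent >= 3:
        return 1.0
    if independent == 2:
        return 0.7
    return 0.4


# A guide plus one template: 2 independent sources.
print(consistency_score(2))  # → 0.7
```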

## Composite Score Calculation

```
final_score = (recency × 0.30) + (explicitness × 0.25) + (authority × 0.20)
            + (specificity × 0.15) + (consistency × 0.10)
```

Then multiply by the category trust weight to get the score used for ranking:
```
ranked_score = final_score × category_trust_weight
```
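The two formulas can be combined into one function. This is a minimal sketch; representing the factor scores as a dictionary is an assumption, while the weights are the ones in the formula. The sample input is the Gong call from the example scoring.

```python
# Factor weights from the final_score formula; they sum to 1.0.
FACTOR_WEIGHTS = {
    "recency": 0.30,
    "explicitness": 0.25,
    "authority": 0.20,
    "specificity": 0.15,
    "consistency": 0.10,
}


def ranked_score(factors: dict[str, float], trust_weight: float) -> float:
    """Weighted sum of the factor scores, scaled by the category weight."""
    # Assumed input shape: one score per factor name.
    final_score = sum(factors[name] * w for name, w in FACTOR_WEIGHTS.items())
    return final_score * trust_weight


call = {"recency": 1.0, "explicitness": 0.2, "authority": 0.4,
        "specificity": 0.7, "consistency": 0.4}
print(round(ranked_score(call, 0.6), 3))  # → 0.345
```

Since the weights sum to 1.0 and no factor exceeds 1.0, a source's `ranked_score` can never exceed its category trust weight.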

### Example Scoring

**Source: "Brand Voice Guidelines v3.2" (Confluence, updated 3 months ago)**
- Recency: 1.0 (3 months old)
- Explicitness: 1.0 (explicit brand instructions)
- Authority: 1.0 (marketing VP authored)
- Specificity: 0.7 (good guidelines, some gaps)
- Consistency: 0.7 (corroborated by email templates)
- Category: AUTHORITATIVE (1.0)
- **Final: (1.0×0.30 + 1.0×0.25 + 1.0×0.20 + 0.7×0.15 + 0.7×0.10) × 1.0 = 0.925**

**Source: "Top Performer Call — Enterprise Close" (Gong, 2 months ago)**
- Recency: 1.0
- Explicitness: 0.2 (inferred from conversational patterns)
- Authority: 0.4 (senior AE)
- Specificity: 0.7 (specific phrases used)
- Consistency: 0.4 (single source)
- Category: CONVERSATIONAL (0.6)
- **Final: (1.0×0.30 + 0.2×0.25 + 0.4×0.20 + 0.7×0.15 + 0.4×0.10) × 0.6 = 0.345**

## Adaptive Scoring: No Authoritative Sources

When discovery finds **zero AUTHORITATIVE sources**, the scoring algorithm adapts to reflect that conversational and operational sources are the primary brand evidence.

### Adjusted Trust Weights (No Authoritative Sources)

| Category | Default Weight | Adapted Weight | Rationale |
|----------|---------------|----------------|-----------|
| AUTHORITATIVE | 1.0 | 1.0 | n/a (none found) |
| OPERATIONAL | 0.8 | 0.9 | Templates become primary explicit evidence |
| CONVERSATIONAL | 0.6 | 0.85 | Transcripts are the best signal for how the brand actually communicates |
| CONTEXTUAL | 0.3 | 0.4 | Design and competitive context is more valuable without formal docs |
| STALE | 0.1 | 0.2 | Even old docs matter more when nothing current exists |
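One way to see what these weights change is to work backward from the 0.5 deep-fetch threshold: a source clears it only when `final_score` exceeds 0.5 divided by its trust weight. A small sketch, with `required_final_score` as a hypothetical helper:

```python
from typing import Optional

THRESHOLD = 0.5
# category: (default weight, adapted weight), from the table
WEIGHTS = {
    "OPERATIONAL": (0.8, 0.9),
    "CONVERSATIONAL": (0.6, 0.85),
    "CONTEXTUAL": (0.3, 0.4),
}


def required_final_score(trust_weight: float) -> Optional[float]:
    """Hypothetical helper: the final_score a source must exceed."""
    needed = THRESHOLD / trust_weight
    # final_score tops out at 1.0, so a bar of 1.0 or more is unreachable.
    return round(needed, 3) if needed < 1.0 else None


for category, (default, adapted) in WEIGHTS.items():
    print(category, required_final_score(default), required_final_score(adapted))
```

For CONVERSATIONAL sources the bar drops from about 0.833 to about 0.588. CONTEXTUAL sources cannot clear the threshold on score under either weight, so they reach deep fetch only through the coverage rules.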

### Adjusted Explicitness Scoring (No Authoritative Sources)

When no authoritative sources exist, conversational patterns carry more prescriptive weight:

- **Score 0.2 → 0.5**: "Inferred from conversational patterns" (these are now the primary brand evidence)
- **Score 0.4 → 0.6**: "Implicit patterns in templates or examples"
- Other explicitness scores (0.7 and 1.0) are unchanged
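The adjustment amounts to a remap of the two lowest bands. A minimal sketch, assuming the input is one of the four rubric values rather than a computed float; the names are hypothetical.

```python
# Only the two lowest explicitness bands are raised.
ADAPTED_EXPLICITNESS = {0.2: 0.5, 0.4: 0.6}


def adapt_explicitness(score: float) -> float:
    """Hypothetical helper; assumes score is an exact rubric value."""
    return ADAPTED_EXPLICITNESS.get(score, score)


print([adapt_explicitness(s) for s in (0.2, 0.4, 0.7, 1.0)])
# → [0.5, 0.6, 0.7, 1.0]
```

The order of the bands is preserved: explicit instructions still outrank inferred patterns, by a smaller margin.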

### Example: Transcript Scoring With Adaptation

**Source: "Top Performer Call — Enterprise Close" (Gong, 2 months ago)**
- Recency: 1.0
- Explicitness: 0.5 (adapted from 0.2, since conversational patterns are now primary evidence)
- Authority: 0.4 (senior AE)
- Specificity: 0.7 (specific phrases used)
- Consistency: 0.4 (single source)
- Category: CONVERSATIONAL (0.85 adapted)
- **Adapted score: (1.0×0.30 + 0.5×0.25 + 0.4×0.20 + 0.7×0.15 + 0.4×0.10) × 0.85 = 0.552**

This puts the transcript well above the 0.5 deep-fetch threshold, ensuring conversational sources meaningfully contribute to guideline generation.

### When to Apply

Apply adaptive scoring when Phase 2 triage produces zero AUTHORITATIVE sources. In that case:
- Use the adjusted trust weights and explicitness scores above
- Flag in the discovery report: "No formal brand guidelines found — scoring adapted to weight conversational and operational sources higher"
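The trigger depends on the whole triaged set, so it would be decided once before any source is scored. A sketch under that assumption; `score_all` and its input shape (category plus factor scores) are hypothetical.

```python
FACTOR_WEIGHTS = {"recency": 0.30, "explicitness": 0.25, "authority": 0.20,
                  "specificity": 0.15, "consistency": 0.10}
DEFAULT_TRUST = {"AUTHORITATIVE": 1.0, "OPERATIONAL": 0.8,
                 "CONVERSATIONAL": 0.6, "CONTEXTUAL": 0.3, "STALE": 0.1}
ADAPTED_TRUST = {"AUTHORITATIVE": 1.0, "OPERATIONAL": 0.9,
                 "CONVERSATIONAL": 0.85, "CONTEXTUAL": 0.4, "STALE": 0.2}
ADAPTED_EXPLICITNESS = {0.2: 0.5, 0.4: 0.6}


def score_all(sources: list[tuple[str, dict[str, float]]]):
    """Hypothetical helper: return (scores, adaptive) for a triaged set."""
    adaptive = all(category != "AUTHORITATIVE" for category, _ in sources)
    trust = ADAPTED_TRUST if adaptive else DEFAULT_TRUST
    scores = []
    for category, factors in sources:
        factors = dict(factors)  # copy so the caller's data is untouched
        if adaptive:
            e = factors["explicitness"]
            factors["explicitness"] = ADAPTED_EXPLICITNESS.get(e, e)
        final = sum(factors[k] * w for k, w in FACTOR_WEIGHTS.items())
        scores.append(final * trust[category])
    # When adaptive is True, the caller adds the flag to the discovery report.
    return scores, adaptive


call = {"recency": 1.0, "explicitness": 0.2, "authority": 0.4,
        "specificity": 0.7, "consistency": 0.4}
scores, adaptive = score_all([("CONVERSATIONAL", call)])
print(round(scores[0], 4), adaptive)  # → 0.5525 True
```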

## Triage Decision Criteria

### Include in Deep Fetch (Top 5-15 sources)
- Ranked score > 0.5
- All AUTHORITATIVE sources regardless of score
- At least one source per category if available, except STALE (this overrides the score threshold)
- At least one source per platform if available
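These rules can be sketched as guaranteed picks first, then score-based picks up to the limit. The names are hypothetical, and the input has already passed the recency cutoffs and exclusions.

```python
from dataclasses import dataclass


@dataclass(frozen=True)
class Source:
    """Hypothetical record for a scored source."""
    name: str
    category: str
    platform: str
    score: float


def select_for_deep_fetch(sources: list[Source], limit: int = 15) -> list[Source]:
    # STALE sources are never fetched; rank the rest by score.
    ranked = sorted((s for s in sources if s.category != "STALE"),
                    key=lambda s: s.score, reverse=True)
    required = [s for s in ranked if s.category == "AUTHORITATIVE"]
    # Add the best source for each uncovered category, then each platform.
    for attr in ("category", "platform"):
        covered = {getattr(s, attr) for s in required}
        for s in ranked:
            if getattr(s, attr) not in covered:
                required.append(s)
                covered.add(getattr(s, attr))
    # Fill any remaining slots with sources above the threshold.
    extras = [s for s in ranked if s.score > 0.5 and s not in required]
    chosen = required + extras[:max(0, limit - len(required))]
    return sorted(chosen, key=lambda s: s.score, reverse=True)
```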

### Flag for Review
- Sources with conflicting information
- STALE sources that may still be referenced by teams
- Sources with high specificity but low authority

### Exclude
- Ranked score < 0.1
- Clearly irrelevant results (e.g., "brand" appears in a product name rather than in brand guidance)
- Duplicate content already captured from another platform
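Flagging and exclusion can apply to the same source: under the default weights a STALE source scores at most 0.1, yet it may still need review. This sketch therefore evaluates them independently. The field names are hypothetical.

```python
from dataclasses import dataclass


@dataclass
class Source:
    """Hypothetical record for a scored source."""
    name: str
    category: str
    score: float
    high_specificity_low_authority: bool = False
    contradicted: bool = False
    still_referenced: bool = False
    irrelevant: bool = False
    duplicate: bool = False


def triage(sources: list[Source]) -> tuple[list[str], list[str]]:
    """Return (flagged, excluded) source names."""
    flagged, excluded = [], []
    for s in sources:
        if (s.contradicted
                or (s.category == "STALE" and s.still_referenced)
                or s.high_specificity_low_authority):
            flagged.append(s.name)
        if s.score < 0.1 or s.irrelevant or s.duplicate:
            excluded.append(s.name)
    return flagged, excluded
```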
