---
name: guideline-generation
description: >
  This skill generates, creates, or builds brand voice guidelines from source
  materials. It should be used when the user asks to "generate brand guidelines",
  "create a style guide", "extract brand voice", "create guidelines from calls",
  "consolidate brand materials", "analyze my sales calls for brand voice",
  "build a brand playbook from documents", "synthesize a voice and tone guide",
  or uploads brand documents, transcripts, or meeting recordings for brand
  analysis. Also triggers when the user has a discovery report and wants to
  convert it into actionable guidelines.
---

# Guideline Generation

Generate comprehensive, LLM-ready brand voice guidelines from any combination of brand documents, sales call transcripts, discovery reports, and direct user input. Turn these raw materials into structured, enforceable guidelines with confidence scores and open questions.

## Inputs

Accept any combination of:
- **Discovery report** from the discover-brand skill (structured, pre-triaged)
- **Brand documents** uploaded or from connected platforms (PDF, PPTX, DOCX, MD, TXT)
- **Conversation transcripts** from Gong, Granola, manual uploads, or Notion meeting notes
- **Direct user input** about their brand voice and values

When a discovery report is provided, use it as the primary input, since its sources are already triaged and ranked. Supplement it with additional analysis as needed.

## Generation Workflow

### 1. Identify and Classify Sources

Determine what the user has provided. If the user has provided no sources:
- Check whether a discovery report exists from a previous `/brand-voice:discover-brand` run
- Check `.claude/brand-voice.local.md` for known brand material locations
- If neither check turns up sources, suggest running discovery first: `/brand-voice:discover-brand`
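A minimal sketch of this fallback chain, with the checks run in the order listed. The `choose_source` helper and its return labels are hypothetical. The caller says whether a discovery report exists and supplies the path to the settings file.

```python
from pathlib import Path


def choose_source(provided: list[str], has_report: bool, settings_file: Path) -> str:
    """Hypothetical helper: label where the inputs should come from."""
    if provided:
        return "user-provided"
    # A discovery report exists from a previous /brand-voice:discover-brand run.
    if has_report:
        return "discovery-report"
    # settings_file points at .claude/brand-voice.local.md.
    if settings_file.is_file():
        return "local-settings"
    return "suggest-discovery"
```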

### 2. Process Sources

**For documents:** Delegate to the document-analysis agent for heavy parsing. Extract voice attributes, messaging themes, terminology, tone guidance, and examples.

**For transcripts:** Delegate to the conversation-analysis agent for pattern recognition. Extract implicit voice attributes, successful language patterns, tone by context, and anti-patterns.

**For discovery reports:** Extract pre-triaged sources, conflicts, and gaps. Use the ranked sources directly.
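One way to picture this routing is a lookup from source kind to handler. In this sketch the kind labels, the `inline` label, and `group_by_handler` are hypothetical.

```python
from collections import defaultdict

# Hypothetical kind labels mapped to the agent that handles each kind.
ROUTES = {
    "document": "document-analysis",
    "transcript": "conversation-analysis",
    "discovery_report": "inline",  # already triaged, so use the ranked sources directly
}


def group_by_handler(sources: list[tuple[str, str]]) -> dict[str, list[str]]:
    """Hypothetical helper: batch (name, kind) pairs by handler."""
    batches: dict[str, list[str]] = defaultdict(list)
    for name, kind in sources:
        if kind not in ROUTES:
            raise ValueError(f"unclassified source: {name}")
        batches[ROUTES[kind]].append(name)
    return dict(batches)
```

Routing on the classified kind rather than the file extension matters because a TXT or MD file could hold either a brand document or a transcript.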

### 3. Synthesize Into Guidelines

Merge all findings into a unified guideline document following the template in `references/guideline-template.md`. Key sections:

**"We Are / We Are Not" Table** — The core brand identity anchor:

| We Are | We Are Not |
|--------|------------|
| [Attribute — e.g., "Confident"] | [Counter — e.g., "Arrogant"] |
| [Attribute — e.g., "Approachable"] | [Counter — e.g., "Casual or sloppy"] |

Derive attributes from the patterns that recur most consistently across sources, and back each row with supporting evidence.

**Voice Constants vs. Tone Flexes** — Clarify what stays fixed and what adapts:
- **Voice** = personality, values, "We Are / We Are Not" — constant across all content
- **Tone** = formality, energy, technical depth — flexes by context

**Tone-by-Context Matrix:**

| Context | Formality | Energy | Technical Depth | Example |
|---------|-----------|--------|-----------------|---------|
| Cold outreach | Medium | High | Low | "[example phrase]" |
| Enterprise proposal | High | Medium | High | "[example phrase]" |
| Social media | Low | High | Low | "[example phrase]" |
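The split between constant voice and flexible tone can be sketched as data: one fixed set of attributes plus a per-context lookup. The values come from the tables above; the `Tone` class and `content_brief` helper are hypothetical.

```python
from dataclasses import dataclass


@dataclass(frozen=True)
class Tone:
    """Hypothetical record for one row of the tone matrix."""
    formality: str
    energy: str
    technical_depth: str


VOICE = ("Confident", "Approachable")  # constant across all content

TONE_BY_CONTEXT = {  # flexes by context
    "Cold outreach": Tone("Medium", "High", "Low"),
    "Enterprise proposal": Tone("High", "Medium", "High"),
    "Social media": Tone("Low", "High", "Low"),
}


def content_brief(context: str) -> tuple[tuple[str, ...], Tone]:
    """Hypothetical helper: pair the fixed voice with the tone for a context."""
    return VOICE, TONE_BY_CONTEXT[context]
```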

### 4. Assign Confidence Scores

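Score each section using the methodology in `references/confidence-scoring.md`. The tiers below are a summary; where they overlap (for example, a single source), follow the thresholds in that file: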
- **High confidence**: 3+ corroborating sources, explicit guidance found
- **Medium confidence**: 1-2 sources, or inferred from patterns
- **Low confidence**: Single source, inferred, or conflicting data
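A minimal sketch of these tiers as a decision rule. Medium and Low both mention single-source and inferred findings, so the tie-break here (a lone source scores Low when its guidance is inferred) follows the voice attribute tiers in `references/confidence-scoring.md`, and the `confidence` helper is hypothetical. The reference file remains the authority.

```python
def confidence(sources: int, explicit: bool, conflicting: bool) -> str:
    """Hypothetical helper: map a section's evidence to a confidence tier."""
    if conflicting or sources < 1:
        return "Low"  # conflicting data scores Low
    if sources >= 3 and explicit:
        return "High"
    if sources == 1 and not explicit:
        return "Low"  # single source and inferred
    # Two sources, one explicit source, or 3+ sources with inferred guidance.
    return "Medium"
```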

### 5. Surface Open Questions

Generate open questions for any ambiguity that cannot be resolved:

```markdown
## Open Questions for Team Discussion

### High Priority (blocks guideline completion)
1. **[Question Title]**
   - What was found: [conflicting or incomplete info]
   - Agent recommendation: [suggested resolution with reasoning]
   - Need from you: [specific decision or confirmation needed]
```

Every open question MUST include an agent recommendation. Frame each ambiguity as a "confirm or override" decision, never a dead end.
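One way to enforce this rule is to make a question without a recommendation impossible to construct. A minimal sketch, assuming the three fields from the template above; the `OpenQuestion` class is hypothetical.

```python
from dataclasses import dataclass


@dataclass(frozen=True)
class OpenQuestion:
    """Hypothetical record mirroring the open-question template."""
    title: str
    found: str
    recommendation: str
    need: str

    def __post_init__(self) -> None:
        # Reject dead ends: a blank recommendation is an error.
        if not self.recommendation.strip():
            raise ValueError(f"missing recommendation: {self.title}")

    def to_markdown(self, number: int) -> str:
        """Render the question as a numbered item with three sub-bullets."""
        return (
            f"{number}. **{self.title}**\n"
            f"   - What was found: {self.found}\n"
            f"   - Agent recommendation: {self.recommendation}\n"
            f"   - Need from you: {self.need}"
        )
```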

### 6. Quality Check

Before presenting, have the quality-assurance agent (defined in `agents/quality-assurance.md`) verify each of the following:
- All major sections populated (including Brand Personality and Content Examples if sources support them)
- At least 3 voice attributes with evidence
- "We Are / We Are Not" table has 4+ rows
- Tone matrix covers at least 3 contexts
- Confidence scores assigned per section
- Source attribution for all extracted elements
- No PII exposed
- Open questions include recommendations
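Several of these checks are countable and could be sketched as a pre-check. The `draft` layout and the `structural_failures` helper are hypothetical, and the sketch covers only the mechanical items; section completeness, source attribution, and PII still need the agent's review.

```python
def structural_failures(draft: dict) -> list[str]:
    """Hypothetical helper: list the countable checks a draft fails."""
    failures = []
    # Assumption: each attribute carries a list of supporting evidence.
    if sum(1 for attr in draft["attributes"] if attr["evidence"]) < 3:
        failures.append("fewer than 3 voice attributes with evidence")
    if len(draft["we_are_rows"]) < 4:
        failures.append("We Are / We Are Not table has fewer than 4 rows")
    if len(set(draft["tone_contexts"])) < 3:
        failures.append("tone matrix covers fewer than 3 contexts")
    # Assumption: section_confidence maps a section name to a tier or None.
    for name, tier in draft["section_confidence"].items():
        if not tier:
            failures.append(f"no confidence score: {name}")
    for question in draft["open_questions"]:
        if not question.get("recommendation"):
            failures.append(f"no recommendation: {question['title']}")
    return failures
```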

### 7. Present Key Findings

Summarize key findings:
- Total number of sections generated, broken down by confidence level
- Strongest voice attribute and most effective message
- Number of open questions (if any)

### 8. Save for Future Sessions

The default save location is `.claude/brand-voice-guidelines.md` inside the user's working folder.

**Important:** The agent's working directory may not be the user's project root (especially in Cowork, where plugins run from a plugin cache directory). Always resolve the path relative to the user's working folder, not the current working directory. If no working folder is set, skip the file save and tell the user that the guidelines will be available only in this conversation.

1. **Resolve the save path.** The file MUST be saved to `.claude/brand-voice-guidelines.md` inside the user's working folder. Confirm the working folder path before writing.
2. **Check whether guidelines already exist** at that path.
3. **If they exist, archive the previous version:** Rename the existing file to `brand-voice-guidelines-YYYY-MM-DD.md` (using today's date) in the same directory.
4. **Save the new guidelines** to `.claude/brand-voice-guidelines.md` inside the working folder.
5. **Confirm to the user** with the full absolute path: "Guidelines saved to `<full-path>`. `/brand-voice:enforce-voice` will find them automatically in future sessions."
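The steps above can be sketched as follows. The `save_guidelines` helper is hypothetical.

```python
from datetime import date
from pathlib import Path
from typing import Optional


def save_guidelines(working_folder: Optional[Path], text: str) -> Optional[Path]:
    """Hypothetical helper: archive any previous version, then save."""
    if working_folder is None:
        return None  # no working folder set, so skip the file save

    target = working_folder / ".claude" / "brand-voice-guidelines.md"
    target.parent.mkdir(parents=True, exist_ok=True)

    if target.exists():
        stamp = date.today().isoformat()  # YYYY-MM-DD
        archive = target.with_name(f"brand-voice-guidelines-{stamp}.md")
        target.rename(archive)

    target.write_text(text, encoding="utf-8")
    return target.resolve()  # absolute path for the confirmation message
```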

The guidelines are also present in this conversation, so `/brand-voice:enforce-voice` can use them immediately without loading from file.

After saving, offer:
1. Walk through the guidelines section by section
2. Start creating content with `/brand-voice:enforce-voice`
3. Resolve open questions

## Privacy and Security

Enforce these privacy constraints throughout the entire generation workflow, not only at output time:
- Redact customer names and contact information from all examples
- Anonymize company names in transcript excerpts if requested
- Flag any sensitive information detected during processing
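A minimal sketch of a first-pass redaction step, assuming customer and company names are already known. The `redact` helper, placeholder labels, and regular expressions are illustrative assumptions, not a complete PII detector.

```python
import re
from typing import Iterable

# Assumption: simplified patterns; the phone pattern can also match dates.
EMAIL = re.compile(r"[\w.+-]+@[\w-]+(?:\.[\w-]+)+")
PHONE = re.compile(r"\+?\(?\d[\d\s().-]{7,}\d")


def redact(text: str, customers: Iterable[str], companies: Iterable[str] = ()) -> tuple[str, list[str]]:
    """Hypothetical helper: return redacted text and the categories to flag."""
    rules = [(EMAIL, "EMAIL"), (PHONE, "PHONE")]
    for label, names in (("CUSTOMER", customers), ("COMPANY", companies)):
        # Longest first, so a full name is replaced before a shorter overlap.
        for name in sorted(names, key=len, reverse=True):
            pattern = re.compile(rf"\b{re.escape(name)}\b", re.IGNORECASE)
            rules.append((pattern, label))

    flagged = set()
    for pattern, label in rules:
        text, count = pattern.subn(f"[{label}]", text)
        if count:
            flagged.add(label)
    return text, sorted(flagged)


# Fictional excerpt; pass companies only when anonymization is requested.
clean, flags = redact(
    "Call Jane Doe at 555-010-0199 or jane@example.com about Acme.",
    customers=["Jane Doe"],
)
```

Pattern matching misses names that are not in the lists, so its output still needs review before an excerpt appears in the guidelines.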

## Reference Files

- **`references/guideline-template.md`** — Complete output template with all sections, field definitions, and formatting guidance
- **`references/confidence-scoring.md`** — Confidence scoring methodology, thresholds, and examples
