# Confidence Scoring Methodology

How to assign and interpret confidence scores for generated brand guidelines.

## Scoring Levels

### High Confidence
The guideline section is well-supported and actionable.

**Criteria (must meet at least 3):**
- 3+ corroborating sources
- Explicit guidance found in at least one AUTHORITATIVE source
- Consistent across document and conversation analysis
- Specific, actionable instructions (not just vague principles)
- No unresolved conflicts

**Example:** The voice attribute "Confident but not arrogant" appears in the official style guide, is demonstrated in email templates, and matches patterns in top performers' calls.

### Medium Confidence
The section is reasonable but could benefit from more data or team confirmation.

**Criteria (must meet at least 2):**
- 1-2 corroborating sources
- Inferred from patterns rather than explicit instruction
- Minor inconsistencies resolved via recency or authority
- Actionable but some interpretation was required
- May have one unresolved conflict

**Example:** Tone for social media is inferred from email templates and one Slack thread, but no official social media guidelines exist.

### Low Confidence
The section is a best-effort recommendation. Team review is strongly recommended.

**Criteria (must meet at least 2):**
- Single source only
- Primarily inferred from indirect evidence
- Significant interpretation required
- Unresolved conflicts between sources
- Limited specificity

**Example:** Competitive positioning derived from a single sales call where a competitor was discussed, with no supporting documentation.
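
The three "must meet at least N" rules can be sketched as a small check over how many criteria a section satisfies at each level. This is a minimal sketch: `assign_level` and its input shape are hypothetical. The criteria do not say what happens when a section qualifies for more than one level, so the sketch assumes the lowest qualifying level wins.

```python
from typing import Optional

# Minimum number of criteria each level requires.
MIN_CRITERIA = {"High": 3, "Medium": 2, "Low": 2}


def assign_level(criteria_met: dict[str, int]) -> Optional[str]:
    """Hypothetical helper: map criteria counts per level to a confidence level."""
    # Assumption: check the most cautious level first, so overlaps resolve downward.
    for level in ("Low", "Medium", "High"):
        if criteria_met.get(level, 0) >= MIN_CRITERIA[level]:
            return level
    # Assumption: if no level qualifies, leave the decision to a reviewer.
    return None


print(assign_level({"High": 3}))              # High
print(assign_level({"Medium": 2, "Low": 2}))  # Low
```

Resolving overlaps downward errs toward asking for review rather than overstating support; a team could reasonably choose the opposite order.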

## Section-Level Scoring Guide

### Voice Attributes
- **High**: Attributes appear in the official brand guide AND are demonstrated in templates or calls
- **Medium**: Attributes appear in one document type only, or are inferred from multiple conversations
- **Low**: Attributes inferred from a single source or from indirect evidence
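
One way to read these rules as code is sketched here. The function and parameter names are hypothetical. The sketch assumes that an attribute stated explicitly in any document type earns at least Medium, and that "multiple conversations" means two or more.

```python
def score_voice(in_brand_guide: bool, demonstrated: bool,
                document_types: int, conversations: int) -> str:
    """Hypothetical scorer for the Voice Attributes section."""
    # Stated officially and shown in templates or calls.
    if in_brand_guide and demonstrated:
        return "High"
    # Assumption: one or more document types, or 2+ conversations, is Medium.
    if document_types >= 1 or conversations >= 2:
        return "Medium"
    # Only a single conversation or indirect evidence remains.
    return "Low"


print(score_voice(False, False, document_types=0, conversations=3))  # Medium
```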

### Messaging Framework
- **High**: Value propositions documented in official materials AND used consistently in sales conversations
- **Medium**: Documented but not observed in practice, OR observed but not documented
- **Low**: Extracted from a single pitch deck or single call
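
The High and Medium rules amount to an AND versus an either-or over two signals. A minimal sketch with hypothetical names, assuming the single-deck-or-call case takes precedence over the other two rules:

```python
def score_messaging(documented: bool, observed: bool,
                    single_deck_or_call: bool) -> str:
    """Hypothetical scorer for the Messaging Framework section."""
    # Assumption: a lone pitch deck or call caps the score at Low.
    if single_deck_or_call:
        return "Low"
    if documented and observed:
        return "High"
    if documented or observed:  # exactly one of the two at this point
        return "Medium"
    # Assumption: no evidence of either kind is treated as Low.
    return "Low"


print(score_messaging(documented=True, observed=False,
                      single_deck_or_call=False))  # Medium
```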

### Tone Matrix
- **High**: Explicit tone guidance exists for the context AND matches observed behavior
- **Medium**: Tone inferred from 3+ examples of content in that context
- **Low**: Tone inferred from 1-2 examples, or extrapolated from similar contexts
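
Tone is scored per context, so a sketch of the rule takes the evidence for one context at a time. The names are hypothetical. The rules do not cover explicit guidance that observed behavior contradicts; the sketch assumes that case falls back to the example count.

```python
def score_tone(explicit_guidance: bool, matches_behavior: bool,
               examples_in_context: int) -> str:
    """Hypothetical scorer for one context in the Tone Matrix."""
    if explicit_guidance and matches_behavior:
        return "High"
    # Assumption: unmatched guidance is scored by example count alone.
    if examples_in_context >= 3:
        return "Medium"
    # 1-2 examples, or none (extrapolated from similar contexts).
    return "Low"


print(score_tone(False, False, examples_in_context=4))  # Medium
```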

### Terminology
- **High**: Terms explicitly listed in a style guide or glossary
- **Medium**: Terms consistently used in templates and calls (pattern-based)
- **Low**: Terms observed in a single document or inferred from brand personality
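
A minimal sketch of the terminology rule, with hypothetical names. It assumes Medium requires consistent use in both templates and calls, so use in only one of them scores Low.

```python
def score_term(in_glossary_or_style_guide: bool,
               used_in_templates: bool, used_in_calls: bool) -> str:
    """Hypothetical scorer for a single term."""
    if in_glossary_or_style_guide:
        return "High"
    # Assumption: "templates and calls" means both are required.
    if used_in_templates and used_in_calls:
        return "Medium"
    return "Low"


print(score_term(False, used_in_templates=True, used_in_calls=True))  # Medium
```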

### Language Patterns (from transcripts)
- **High**: Pattern observed in 5+ calls across multiple speakers
- **Medium**: Pattern observed in 3-4 calls or from a single top performer
- **Low**: Pattern observed in 1-2 calls only
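
These thresholds can be sketched as a function of call count and speaker count. The names are hypothetical, and two edge cases are assumptions: 5+ calls from one speaker score Medium, and a pattern from a top performer scores Medium even when it appears in only 1-2 calls.

```python
def score_language_pattern(calls: int, speakers: int,
                           from_top_performer: bool = False) -> str:
    """Hypothetical scorer for one language pattern seen in transcripts."""
    if calls >= 5 and speakers >= 2:
        return "High"
    # Assumption: 5+ calls from a single speaker land here, and a top
    # performer's pattern is Medium regardless of call count.
    if calls >= 3 or from_top_performer:
        return "Medium"
    return "Low"


print(score_language_pattern(calls=6, speakers=3))  # High
print(score_language_pattern(calls=6, speakers=1))  # Medium
```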

### Transcript-Primary Scenarios

When guidelines are generated primarily from conversational sources (no AUTHORITATIVE documents available):
- Voice Attributes derived from 5+ transcripts = **Medium** (not Low)
- Messaging Framework from consistent patterns across 5+ calls = **Medium**
- Language Patterns weight increases from 10% to 20% in the aggregate calculation, and Voice Attributes weight drops from 30% to 20%, so the weights still sum to 100%

Note this in the guideline metadata: "Guidelines generated primarily from conversational sources — team review recommended to formalize."
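
The weight shift is a transfer of 10 percentage points between two sections. A minimal sketch using the default weights from the Aggregate Confidence table; `section_weights` is a hypothetical helper, and it assumes the absence of AUTHORITATIVE documents is what triggers the shift.

```python
# Default weights, in whole percentage points.
DEFAULT_WEIGHTS = {
    "Voice Attributes": 30,
    "Messaging Framework": 25,
    "Tone Matrix": 20,
    "Terminology": 15,
    "Language Patterns": 10,
}


def section_weights(has_authoritative_docs: bool) -> dict[str, int]:
    """Hypothetical helper: return the weights to use for this run."""
    weights = dict(DEFAULT_WEIGHTS)  # copy so the defaults are not mutated
    # Assumption: no AUTHORITATIVE documents means transcript-primary.
    if not has_authoritative_docs:
        weights["Voice Attributes"] -= 10
        weights["Language Patterns"] += 10
    return weights


adjusted = section_weights(has_authoritative_docs=False)
print(adjusted["Voice Attributes"], adjusted["Language Patterns"])  # 20 20
```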

## Aggregate Confidence

Calculate overall guideline confidence as the weighted average of section scores:

| Section | Weight |
|---------|--------|
| Voice Attributes | 30% |
| Messaging Framework | 25% |
| Tone Matrix | 20% |
| Terminology | 15% |
| Language Patterns | 10% |

Convert each section's level to a numeric score before weighting: High = 1.0, Medium = 0.6, Low = 0.3
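
Written as a formula, the calculation can be summarized as follows. The symbols are introduced here for illustration only: $w_i$ is the weight of section $i$ as a fraction, $s_i$ is its numeric score, and $S$ is the overall confidence.

$$
S = \sum_{i=1}^{5} w_i \, s_i, \qquad \sum_{i=1}^{5} w_i = 1, \qquad s_i \in \{1.0,\ 0.6,\ 0.3\}
$$

Because the weights sum to 1, $S$ ranges from 0.3 (every section Low) to 1.0 (every section High).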

**Example:**
- Voice Attributes: High (1.0 × 0.30 = 0.30)
- Messaging Framework: Medium (0.6 × 0.25 = 0.15)
- Tone Matrix: Medium (0.6 × 0.20 = 0.12)
- Terminology: High (1.0 × 0.15 = 0.15)
- Language Patterns: Low (0.3 × 0.10 = 0.03)
- **Overall: 0.75 = Medium-High confidence**

**Aggregate score thresholds:**
- 0.85–1.0 = High
- 0.60–0.84 = Medium
- Below 0.60 = Low
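
The weighted average and the thresholds can be sketched together. The weights, scores, and cutoffs come from this section; the function names are hypothetical, and treating each cutoff as inclusive of its lower bound is an assumption.

```python
from fractions import Fraction

# Exact fractions avoid floating-point drift at the 0.85 and 0.60 cutoffs.
SCORES = {"High": Fraction("1.0"), "Medium": Fraction("0.6"), "Low": Fraction("0.3")}
WEIGHTS = {
    "Voice Attributes": Fraction("0.30"),
    "Messaging Framework": Fraction("0.25"),
    "Tone Matrix": Fraction("0.20"),
    "Terminology": Fraction("0.15"),
    "Language Patterns": Fraction("0.10"),
}


def aggregate_score(levels: dict[str, str]) -> Fraction:
    """Hypothetical helper: weighted average of the section scores."""
    return sum((w * SCORES[levels[name]] for name, w in WEIGHTS.items()), Fraction(0))


def aggregate_level(score: Fraction) -> str:
    """Hypothetical helper: map a score to a level (lower bounds assumed inclusive)."""
    if score >= Fraction("0.85"):
        return "High"
    if score >= Fraction("0.60"):
        return "Medium"
    return "Low"


# The worked example from this section.
example = {
    "Voice Attributes": "High",
    "Messaging Framework": "Medium",
    "Tone Matrix": "Medium",
    "Terminology": "High",
    "Language Patterns": "Low",
}
score = aggregate_score(example)
print(float(score), aggregate_level(score))  # 0.75 Medium
```

Exact arithmetic matters because some combinations land precisely on a cutoff: all sections Medium gives 0.60, and Tone Matrix Medium with Language Patterns Low and the rest High gives 0.85.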

## Presentation

Present confidence alongside each section header:

```markdown
## Voice Attributes (Confidence: High)
[content]

## Tone Matrix (Confidence: Medium)
[content — note: no official social media guidelines found, tone inferred from email patterns]
```

For Medium and Low confidence sections, include a brief note explaining why confidence is limited and what would raise it.
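
If sections are rendered programmatically, the note requirement can be enforced at render time. A minimal sketch: `render_section` is hypothetical, and it raises an error when a Medium or Low section has no note.

```python
from typing import Optional


def render_section(title: str, level: str, content: str,
                   note: Optional[str] = None) -> str:
    """Hypothetical helper: build a section with its confidence label."""
    # Medium and Low sections need a note.
    if level in ("Medium", "Low") and not note:
        raise ValueError(f"{title}: {level} confidence requires a note")
    lines = [f"## {title} (Confidence: {level})", content]
    if note:
        lines[-1] = f"{content} — note: {note}"
    return "\n".join(lines)


print(render_section(
    "Tone Matrix", "Medium", "[content]",
    note="no official social media guidelines found; adding them would raise confidence",
))
```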

## Relationship to Open Questions

Low confidence sections, and Medium confidence sections with a minor inconsistency, should generate corresponding open questions:

- **Low confidence + conflict** = High Priority open question
- **Low confidence + gap** = Medium Priority open question
- **Medium confidence + minor inconsistency** = Low Priority open question

Every open question includes a recommendation that, if confirmed, would raise the section's confidence score.
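
The priority rules form a small lookup table keyed on confidence level and issue type. A minimal sketch: `OpenQuestion`, `make_open_question`, and the issue labels are hypothetical.

```python
from dataclasses import dataclass

# (confidence level, issue type) -> open question priority
PRIORITY = {
    ("Low", "conflict"): "High",
    ("Low", "gap"): "Medium",
    ("Medium", "minor inconsistency"): "Low",
}


@dataclass
class OpenQuestion:
    """Hypothetical record; the recommendation field is required."""
    section: str
    priority: str
    recommendation: str


def make_open_question(section: str, level: str, issue: str,
                       recommendation: str) -> OpenQuestion:
    """Hypothetical helper: build an open question for a combination listed above."""
    priority = PRIORITY[(level, issue)]
    return OpenQuestion(section, priority, recommendation)


question = make_open_question(
    "Messaging Framework", "Low", "gap",
    "Confirm competitive positioning in official materials",
)
print(question.priority)  # Medium
```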
