# Brand Guidelines Output Template

The complete structure for generated brand voice guidelines. The raw markdown template follows: copy it and fill in each section from the sources you discovered and analyzed. Omit sections with no data rather than including empty placeholders.

# [Company Name] Brand Voice Guidelines

## Generation Metadata
- Created: [date]
- Version: [N] (incremented from previous if updating)
- Replaces: [previous version date, if applicable]
- Sources: [list of documents and/or conversations analyzed]
- Documents processed: [N]
- Conversations analyzed: [N]
- Discovery report used: [Yes/No]
- Overall confidence: [High/Medium/Low]

---

## Executive Summary

[2-3 paragraph overview of the brand voice. What makes this brand distinctive?
What is the core personality? How should content feel to the reader?]

---

## We Are / We Are Not

This table anchors the brand identity. Voice is constant: it doesn't change by channel or audience.

| We Are | We Are Not |
|--------|------------|
| **[Attribute 1]** — [brief description] | **[Counter 1]** — [what to avoid] |
| **[Attribute 2]** — [brief description] | **[Counter 2]** — [what to avoid] |
| **[Attribute 3]** — [brief description] | **[Counter 3]** — [what to avoid] |
| **[Attribute 4]** — [brief description] | **[Counter 4]** — [what to avoid] |
| **[Attribute 5]** — [brief description] | **[Counter 5]** — [what to avoid] |

### Voice Attributes Detail

For each "We Are" attribute:

#### [Attribute 1]: [Name]
- **What it means**: [detailed description]
- **How it shows up**: [specific behaviors in content]
- **What to avoid**: [the "We Are Not" counterpart, expanded]
- **Evidence**: [source quote or pattern, with citation]
- **Confidence**: [High/Medium/Low]

[Repeat for each attribute]

---

## Brand Personality

- **Archetype**: [e.g., "The Expert Friend" — technically deep but never condescending]
- **If our brand were a person**: [brief personality sketch]
- **Core values expressed in voice**: [list]

---

## Messaging Framework

### Primary Value Proposition
[Core value statement — one sentence]

Variations observed:
- "[Variation 1]" (Source: [doc])
- "[Variation 2]" (Source: [doc])

### Key Message Pillars

1. **[Pillar Name]**
   - Core idea: [one sentence]
   - When to use: [contexts]
   - Example phrasing: "[quote]"
   - Frequency in conversations: [X]% (if transcript data available)
   - Effectiveness: [High/Medium/Low] (if outcome data available)

2. **[Pillar Name]**
   [same format]

3. **[Pillar Name]**
   [same format]

### Competitive Positioning
- vs. [Competitor A]: [how we differentiate]
- vs. [Competitor B]: [how we differentiate]
- vs. Status Quo: [why change is worth it]

---

## Tone-by-Context Matrix

Voice is constant; tone flexes by context along three dimensions: formality, energy, and technical depth.

| Context | Formality | Energy | Technical Depth | Key Principle |
|---------|-----------|--------|-----------------|---------------|
| Cold outreach | Medium | High | Low | Hook fast, earn attention |
| Discovery calls | Medium | Medium-High | Medium | Ask more than tell |
| Demo / presentation | Medium-High | High | High | Show, don't just describe |
| Enterprise proposal | High | Medium | High | ROI and precision |
| Follow-up email | Medium | Medium | Low-Medium | Add new value each touch |
| Social media | Low-Medium | High | Low | Brevity and personality |
| Customer success | Medium | Warm | Medium | Empathy and competence |
| Internal comms | Low | Medium | Varies | Authentic, less polished |

### Context-Specific Guidelines

#### Cold Outreach
- **Overall tone**: [description]
- **Opening approach**: [what works]
- **Do's**: [list]
- **Don'ts**: [list]
- **Example**: "[sample opening line]"

#### Discovery Calls
[same structure]

#### Proposals & RFPs
[same structure]

#### Social Media
[same structure]

---

## Terminology Guide

### Must-Use Terms
| Term | Usage | Instead Of | Example |
|------|-------|------------|---------|
| [term] | [when/how to use] | [what it replaces] | "[in a sentence]" |

### Preferred Terms
| Term | Usage | Example |
|------|-------|---------|
| [term] | [guidance] | "[in a sentence]" |

### Avoid These Terms
| Term | Reason | Alternative |
|------|--------|-------------|
| [term] | [why to avoid] | [what to use instead] |

### Never-Use Terms
| Term | Reason |
|------|--------|
| [term] | [why this is prohibited] |

---

## Language That Works

Ranked by effectiveness, based on conversation analysis (omit this section if no transcript data is available):

### Top Phrases
1. **"[Phrase]"** — Context: [when to use], Why it works: [analysis]
2. **"[Phrase]"** — Context: [when to use], Why it works: [analysis]

### Questions That Engage
1. **"[Question]"** — Leads to: [typical outcome]
2. **"[Question]"** — Leads to: [typical outcome]

### Objection Handling Patterns
1. **Objection**: "[common objection]"
   **Response pattern**: "[how top performers respond]"
   **Why it works**: [analysis]

---

## Language to Avoid

### Anti-Patterns
1. **"[Phrase/pattern]"** — Problem: [what happens], Better: "[alternative]"
2. **"[Phrase/pattern]"** — Problem: [what happens], Better: "[alternative]"

---

## Content Examples

### Excellent Examples
[Full example with annotation explaining what makes it on-brand]

### Examples to Avoid
[Full example with annotation explaining what's off-brand and how to fix it]

---

## Confidence Scores

| Section | Confidence | Basis | Sources |
|---------|------------|-------|---------|
| Voice Attributes | [H/M/L] | [why] | [N sources] |
| Messaging Framework | [H/M/L] | [why] | [N sources] |
| Tone Matrix | [H/M/L] | [why] | [N sources] |
| Terminology | [H/M/L] | [why] | [N sources] |
| Language Patterns | [H/M/L] | [why] | [N sources] |

---

## Open Questions for Team Discussion

### High Priority (blocks guideline completion)
1. **[Question Title]**
   - What was found: [description of ambiguity]
   - Agent recommendation: [suggested resolution]
   - Need from you: [specific decision]

### Medium Priority (improves quality)
[same format]

### Low Priority (nice to have)
[same format]

---

## Data Gaps & Recommendations

[What's missing and specific actions to fill gaps]

- [ ] [Gap 1]: [recommendation to fill it]
- [ ] [Gap 2]: [recommendation to fill it]

---

## Appendix: Sources

| # | Source | Platform | Type | Date | Key Sections Used | Confidence |
|---|--------|----------|------|------|-------------------|------------|
| 1 | [title] | [platform] | [AUTHORITATIVE/OPERATIONAL/etc.] | [date] | [sections] | [H/M/L] |

---

## Template Usage Notes

- If transcript data is unavailable, omit the "Language That Works" and "Language to Avoid" sections
- If only documents are available (no transcripts), note this in the Generation Metadata section
- The "We Are / We Are Not" table should have at least 4 rows, ideally 5-7
- The tone matrix should cover at least cold outreach, proposals, and social media
- All examples must have source attribution
- Every open question must include an agent recommendation
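
Several of these rules can be checked mechanically before a draft goes to the team. Below is a minimal sketch, assuming the draft keeps this template's headings and labels verbatim and that "no transcripts" is recorded as `Conversations analyzed: 0`. The helper names and message strings are hypothetical, and source attribution is not checked.

```python
import re
from typing import List, Optional

# "proposal" is a substring match, so it also accepts "Enterprise proposal".
REQUIRED_CONTEXTS = ("cold outreach", "proposal", "social media")
TRANSCRIPT_SECTIONS = ("Language That Works", "Language to Avoid")


def section(doc: str, title: str) -> Optional[str]:
    """Hypothetical helper: body of '## title' up to the next level-2 heading."""
    pattern = rf"^## {re.escape(title)}[ \t]*\n(.*?)(?=^## |\Z)"
    match = re.search(pattern, doc, flags=re.M | re.S)
    return match.group(1) if match else None


def table_rows(body: str) -> List[str]:
    """Hypothetical helper: data rows, assuming one table per section."""
    lines = [line for line in body.splitlines() if line.startswith("|")]
    return lines[2:]  # drop the header and separator rows


def check_guidelines(doc: str) -> List[str]:
    """Hypothetical checker: return one message per rule violation found."""
    problems = []

    identity = section(doc, "We Are / We Are Not")
    if identity is not None and len(table_rows(identity)) < 4:
        problems.append("identity table needs at least 4 rows")

    tone = section(doc, "Tone-by-Context Matrix")
    if tone is not None:
        # The first cell of each data row is the context name.
        contexts = [row.split("|")[1].strip().lower() for row in table_rows(tone)]
        for required in REQUIRED_CONTEXTS:
            if not any(required in context for context in contexts):
                problems.append(f"tone matrix missing: {required}")

    # Assumption: a count of 0 in the metadata means no transcript data.
    if re.search(r"^- Conversations analyzed: 0[ \t]*$", doc, flags=re.M):
        for title in TRANSCRIPT_SECTIONS:
            if section(doc, title) is not None:
                problems.append(f"omit without transcripts: {title}")

    questions = section(doc, "Open Questions for Team Discussion")
    if questions is not None:
        # Each question starts with a numbered, bolded title.
        for item in re.split(r"^\d+\. \*\*", questions, flags=re.M)[1:]:
            if "Agent recommendation:" not in item:
                title = item.split("**", 1)[0]
                problems.append(f"no recommendation: {title}")

    return problems


if __name__ == "__main__":
    # Illustrative draft only.
    draft = (
        "## Generation Metadata\n"
        "- Conversations analyzed: 0\n\n"
        "## Tone-by-Context Matrix\n"
        "| Context | Formality |\n"
        "|---------|-----------|\n"
        "| Cold outreach | Medium |\n"
        "| Enterprise proposal | High |\n\n"
        "## Language That Works\n"
    )
    for problem in check_guidelines(draft):
        print(problem)
    # tone matrix missing: social media
    # omit without transcripts: Language That Works
```

A section that is absent is skipped rather than flagged, since the template allows omitting sections with no data.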
